AI capabilities and limitations

Build an accurate mental model of what large language models can and cannot do: next-token prediction, knowledge, working memory, steerability, and context limits.

3.5 hr · 1 quiz

What you’ll learn

By the end of this course, you’ll be able to:
  • Distinguish generative AI from classification and prediction AI, and frame its four core properties as capability-to-limitation continuums
  • Explain the two-stage training process (pretraining and fine-tuning) and recognize the behavioral fingerprints it leaves: sycophancy, verbosity, over-caution, and loose confidence calibration
  • Explain Next Token Prediction as the core generative mechanism and identify where fabrication concentrates
  • Describe how the knowledge cutoff and uneven training coverage shape what a model knows, and recognize when web search, retrieval, or tool use is the fix
  • Explain the context window as a hard-edged limit and apply context-placement strategies like front-loading, chunking, and re-supplying critical information
  • Predict where instruction-following is tight versus loose, and recognize reasoning drift and letter-over-spirit as steerability failures
  • Diagnose real-world AI failures by naming which properties are colliding and choose a targeted fix
  • Connect the four properties to the 4D Framework and practice calibrated trust by locating tasks on each continuum

Most people's first experience with a generative AI system is a mix of delight and confusion. It produces a polished summary of a dense report in seconds, then confidently invents a citation that doesn't exist. It follows a detailed instruction perfectly, then ignores a simple one in the very next message. Without a mental model of what's happening underneath, these moments feel random — and it's hard to know whether to trust the next output, or how to fix the last one.

This course gives you that mental model. It's the companion to AI Fluency: Framework & Foundations. Where that course teaches the human competencies (Delegation, Description, Discernment, Diligence), this one teaches the machine properties those competencies respond to. You can take the two in either order, and together they form a complete picture of effective human-AI collaboration.

We organize the course around four properties that shape what an AI system can and can't do for you: Next Token Prediction (where AI answers come from), Knowledge (what the model actually knows, and why it can be confidently wrong), Working Memory (what it's paying attention to right now, and what falls off the edge), and Steerability (how much control your instructions really give you). Each property sits on a spectrum from capability to limitation, and each section pairs a short explanation with a hands-on exercise so you can feel where the edges are rather than just read about them.

The final section looks at what happens when these properties collide — because in real use, they always do. A long document pushes against working memory while also straying into knowledge the model doesn't have; a vague instruction tests steerability at the same moment next-token prediction is reaching for whatever sounds most plausible. We close with a practical diagnostic: how to look at an unexpected output, recognize which kind of unexpected it is, locate roughly where on the capability-to-limitation continuum your task landed, and respond with a targeted fix instead of a generic retry.

Prerequisites

None. This course assumes no technical background and no prior experience with AI tools. If you've already completed AI Fluency: Framework & Foundations, you'll recognize where each property connects to the 4Ds, but it's not required.

Who this is for

Anyone who uses, or is about to start using, generative AI in their work or studies and wants to understand why it behaves the way it does. Educators, students, knowledge workers, and team leads will all find the same core model useful, because the properties it describes don't change across use cases.

Inside the course

Getting started

3 lessons

The word 'AI' covers a lot of ground. This section narrows it to the kind of system you'll actually be working with — large language models — and explains how two training stages, pretraining and fine-tuning, turn a raw text predictor into the helpful assistant you interact with. Along the way you'll meet the four-property framework that organizes the rest of the course.

Next Token Prediction

2 lessons

Every answer an AI gives is built one token at a time, by predicting what should come next. This section shows what that means in practice: why the model is excellent at well-worn paths like summarizing or reformatting, why it can produce things that sound true but aren't, and how to recognize when a task is pushing into territory where prediction alone isn't enough.
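If you like seeing the moving parts, here is a minimal sketch of that loop. It swaps in a toy bigram model (one word of context, always picking the most frequent follower) for a real language model, which uses a neural network, subword tokens, and far more context. The corpus and function names are made up for illustration.

```python
from collections import Counter, defaultdict

# Hypothetical three-sentence "training set", invented for illustration.
CORPUS = (
    "the report was published in 2019 . "
    "the report was published in 2019 . "
    "the study was published in 2021 ."
)


def train_bigrams(text):
    """Count which word follows which (words stand in for tokens)."""
    tokens = text.split()
    counts = defaultdict(Counter)
    for current, following in zip(tokens, tokens[1:]):
        counts[current][following] += 1
    return counts


def generate(counts, prompt, max_new_tokens=10):
    """Extend the prompt one token at a time with the likeliest follower."""
    tokens = prompt.split()
    for _ in range(max_new_tokens):
        candidates = counts.get(tokens[-1])
        if not candidates:
            break  # nothing ever followed this token in the corpus
        next_token = candidates.most_common(1)[0][0]
        tokens.append(next_token)
        if next_token == ".":
            break
    return " ".join(tokens)


model = train_bigrams(CORPUS)
print(generate(model, "the study"))
# the study was published in 2019 .
```

The sentence is fluent and wrong: the corpus dates the study to 2021, but "2019" is the more common continuation of "in". Nothing in the loop checks the claim. It only asks what usually comes next.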

Knowledge

2 lessons

A model knows what was in its training data — frequently, recently, and consistently. This section unpacks what that implies: it's strong on mainstream topics and popular languages, weaker on anything rare, recent, niche, or contested. You'll practice judging where a question sits on that spectrum, so you know when to trust the answer and when to bring your own sources.
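One rough way to picture that judgment is to ask how often a topic appeared before the cutoff and how much the sources agreed. The sketch below assumes you could inspect the training data as labeled records, which you generally can't with a real model. The records, cutoff year, thresholds, and function names are all hypothetical.

```python
from collections import Counter

CUTOFF_YEAR = 2023  # hypothetical knowledge cutoff

# Hypothetical records: (topic, answer the document gives, year written).
DOCUMENTS = (
    [("mainstream", "A", 2020)] * 4
    + [("rare", "A", 2020)]
    + [("recent", "A", 2025)] * 4
    + [("contested", "A", 2020)] * 2
    + [("contested", "B", 2020)] * 2
)


def support(topic):
    """Return (mentions before the cutoff, share backing the top answer)."""
    answers = [
        answer
        for doc_topic, answer, year in DOCUMENTS
        if doc_topic == topic and year <= CUTOFF_YEAR
    ]
    if not answers:
        return 0, 0.0
    top_count = Counter(answers).most_common(1)[0][1]
    return len(answers), top_count / len(answers)


def bring_own_sources(topic, min_mentions=3, min_agreement=0.8):
    """Flag thin or conflicting coverage; the thresholds are assumptions."""
    mentions, agreement = support(topic)
    return mentions < min_mentions or agreement < min_agreement


for name in ("mainstream", "rare", "recent", "contested"):
    print(name, support(name), bring_own_sources(name))
```

Only the mainstream topic passes. The other three fail for different reasons: too few mentions, nothing written before the cutoff, and sources that split evenly.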

Working Memory

2 lessons

The context window is the model's working memory: everything it can pay attention to right now, and nothing else. This section covers what fits, what quietly falls off the edge, why attention isn't uniform across a long document, and why a fresh session doesn't remember the last one. You'll learn to size up a task against the window before you start, instead of discovering the limit mid-conversation.
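Here is a minimal sketch of the hard edge, under two assumptions: words stand in for tokens, and the oldest messages are dropped first once the window is full. Real products count subword tokens and may summarize or refuse instead of dropping. The window size, messages, and function names are hypothetical.

```python
WINDOW = 18  # hypothetical limit, tiny on purpose


def count_tokens(text):
    """Assumption: one word equals one token."""
    return len(text.split())


def fits(messages, window):
    """Size up the task before starting: does everything fit at once?"""
    return sum(count_tokens(message) for message in messages) <= window


def visible_messages(messages, window):
    """Keep the newest messages that fit and drop everything older."""
    kept, used = [], 0
    for message in reversed(messages):
        cost = count_tokens(message)
        if used + cost > window:
            break
        kept.append(message)
        used += cost
    return kept[::-1]  # restore chronological order


history = [
    "Always answer in French.",              # 4 tokens
    "Here is section one of the contract.",  # 7 tokens
    "Here is section two of the contract.",  # 7 tokens
    "Summarize both sections.",              # 3 tokens
]

print(fits(history, WINDOW))  # False (21 tokens, room for 18)
print(visible_messages(history, WINDOW))

# Re-supply the instruction as the newest message.
print(visible_messages(history + [history[0]], WINDOW))
```

In the first pass, the French instruction falls off with no warning. Re-supplying it brings it back but pushes section one out, which is the point at which chunking the task starts to make sense.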

Steerability

2 lessons

Your instructions are how you steer, but not all instructions land equally. Short, concrete, verifiable asks ('respond as a table', 'under 100 words') work reliably; long reasoning chains, abstract requests, and demands for precision the model has to produce unaided (exact character counts, for instance) are where steering starts to slip. This section helps you tell the difference and rewrite a wobbly instruction into one the model can actually follow.
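A handy test for 'verifiable' is whether you could check the response mechanically. This sketch does that for the two sample asks, assuming 'table' means pipe-delimited rows and 'words' means whitespace-separated chunks. The function names and the sample response are made up for illustration.

```python
def under_word_limit(text, limit=100):
    """Check 'under 100 words' (assumption: words are split on whitespace)."""
    return len(text.split()) < limit


def looks_like_table(text):
    """Check 'respond as a table' (assumption: pipe-delimited rows)."""
    rows = [line.strip() for line in text.strip().splitlines()]
    return len(rows) >= 2 and all(
        row.startswith("|") and row.endswith("|") for row in rows
    )


# Hypothetical model response.
response = """
| Property | Typical limit |
| --- | --- |
| Knowledge | training cutoff |
| Working Memory | context window |
"""

print(under_word_limit(response))  # True
print(looks_like_table(response))  # True
```

An ask like 'make it more insightful' has no comparable check, which is a hint that it's worth rewriting into something concrete.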

Putting it all together and next steps

3 lessons

Real tasks rarely test one property at a time. A long contract review strains working memory while reaching past the model's knowledge; a vague creative brief tests steerability right where next-token prediction wants to fill in something plausible. This section shows you how the four properties collide, and gives you a diagnostic for any unexpected output: name which property is in play, place the task on its spectrum, and apply a targeted fix instead of just trying again.
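The first and last steps of that diagnostic (name the property, pick a fix) can be sketched as a lookup. The symptom labels and their pairing with properties are assumptions for illustration, not the course's official rubric, and placing a task on its spectrum is still your call.

```python
# Hypothetical mapping: symptom -> (property in play, targeted fix).
PLAYBOOK = {
    "invented a citation": (
        "Next Token Prediction",
        "check the specifics against a source",
    ),
    "missed a recent change": (
        "Knowledge",
        "use web search, retrieval, or a tool",
    ),
    "lost an early detail": (
        "Working Memory",
        "front-load, chunk, or re-supply the detail",
    ),
    "followed the letter, not the spirit": (
        "Steerability",
        "rewrite the ask as short, concrete, and verifiable",
    ),
}


def diagnose(symptoms):
    """Return one (property, fix) pair per recognized symptom, in order."""
    return [PLAYBOOK[symptom] for symptom in symptoms if symptom in PLAYBOOK]


# A long contract review in which two properties collide.
findings = diagnose(["lost an early detail", "missed a recent change"])
for prop, fix in findings:
    print(f"{prop}: {fix}")
```

The function returns a list rather than a single answer because a collision usually calls for more than one fix.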