AI Fluency for Builders

This course helps builders develop AI fluency, increasing their impact and efficiency while they continue to own the full arc from problem to shipped solution.

9 lessons · 3 hr · 1 quiz · Completion badge

What you’ll learn

By the end of this course, you’ll be able to:
  • Define AI Fluency and the 4D Framework (Delegation, Description, Discernment, Diligence) and explain how each applies to your role as a builder
  • Identify what current AI does well and where it reliably falls short, so you can set clear-eyed expectations for builder tasks
  • Decompose a customer problem across the builder's toolkit and decide what role AI plays at each stage
  • Write acceptance tests that define done before a single line of code exists
  • Translate a user need into a precise AI instruction using the Description Chain
  • Evaluate AI-generated work across five lenses: correctness, quality, fit, experience, and responsibility
  • Critique AI-generated designs using feedback specific enough to act on
  • Take full ownership of what you ship and make the call: ship it, fix it, or stop it

At Anthropic, we believe that empowering people with AI, and ensuring that AI makes safe contributions to society, requires engaging with a wide range of human perspectives and experiences. Builders (product people, engineers, and makers) are uniquely positioned to use AI to amplify what they create, but only if they approach it intentionally, with clear judgment and purpose.

This course helps builders develop practical AI collaboration skills through the 4D Framework (Delegation, Description, Discernment, and Diligence). We’ll explore how the framework applies to real builder tasks, from framing a customer problem to shipping a product, and consider what it means to integrate AI responsibly across the full arc of building.

This course is built in partnership with CodePath, drawing on research with engineers and product builders about their actual needs, concerns, and aspirations for AI adoption.

It builds on our AI Fluency: Framework & Foundations course and is adapted specifically for the builder context, where the speed of implementation and the human role in judgment create unique considerations for AI collaboration.

This course covers the foundational AI Fluency concepts only briefly. For a deeper understanding, participants should complete AI Fluency: Framework & Foundations before beginning this builder-focused curriculum.

We also recommend having access to an AI tool for hands-on practice. Examples in this course use Claude.ai, but any AI assistant will work.

About the partners

This course was created through a partnership between Anthropic and CodePath. Anthropic is a frontier AI safety company and the maker of Claude. CodePath is a nonprofit reprogramming computer science education to create the first AI-native generation of builders.

Inside the course

Introduction and AI Fluency framework

2 lessons

Define AI Fluency and meet the four interconnected competencies (Delegation, Description, Discernment, and Diligence) that ground every productive AI collaboration in a builder's work. You'll build a reusable brief that hands AI your values, constraints, and context; learn to tell the inner loop from the outer loop; and map your current work to the 4Ds to find your biggest opportunity.

How AI works

1 lesson

Build a working mental model of what generative AI can and can't do reliably. You'll see how large language models like Claude are built, the developments that made them possible, and where they predictably fall short, so you understand why those limits matter for what you choose to build with AI.

The 4D framework for builders

2 lessons

Put Delegation and Description to work on real builder tasks: decide what to hand to AI and which judgment calls to keep for yourself, write acceptance tests that define done before a single line of code exists, and follow the Description Chain from a messy user need to a precise instruction AI can act on.
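
As a rough illustration of defining done first, here is a minimal sketch in Python. The bill-splitting feature, the criteria, and every function name are hypothetical and are not taken from the course materials. The idea is that you write the checks before any implementation exists, then run whatever draft AI produces against them.

```python
from collections.abc import Callable

# Hypothetical user need: "Split a bill evenly without losing a cent."
# Assumed interface: split_bill(total_cents, people) -> one share per person.
SplitBill = Callable[[int, int], list[int]]


def failed_criteria(split_bill: SplitBill) -> list[str]:
    """Return the acceptance criteria that a candidate implementation fails."""
    failures = []
    shares = split_bill(1000, 3)  # $10.00 does not divide evenly by three

    if len(shares) != 3:
        failures.append("one share per person")
    if sum(shares) != 1000:
        failures.append("shares add up to the total")
    if shares and max(shares) - min(shares) > 1:
        failures.append("shares differ by at most one cent")

    # Only a ValueError counts as deliberately rejecting an empty group.
    try:
        split_bill(1000, 0)
        rejected = False
    except ValueError:
        rejected = True
    except Exception:
        rejected = False  # an accidental crash is not input validation
    if not rejected:
        failures.append("zero people raises ValueError")

    return failures


def first_draft(total_cents: int, people: int) -> list[int]:
    # Hypothetical plausible draft: floor division drops the leftover cents.
    return [total_cents // people] * people


def revised_draft(total_cents: int, people: int) -> list[int]:
    # Hypothetical fix: validate input and hand out leftover cents one each.
    if people < 1:
        raise ValueError("people must be at least 1")
    base, extra = divmod(total_cents, people)
    return [base + 1] * extra + [base] * (people - extra)


print(failed_criteria(first_draft))
# ['shares add up to the total', 'zero people raises ValueError']
print(failed_criteria(revised_draft))
# []
```

Because the criteria describe outcomes rather than a particular implementation, they can double as part of the instruction you give AI, and each failure names specific feedback to send back.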

Discernment for builders

2 lessons

Apply Discernment to everything AI produces. You'll evaluate AI-generated code across five lenses and critique AI-built user experiences with feedback specific enough to act on, so "it works" stops being the bar and your taste becomes the differentiator.

Tying it all together

1 lesson

Bring Diligence full circle by owning what you ship, from whether it should exist to whether it's serving users after launch. You'll learn to make the call to ship it, fix it, or stop it, with feedback loops and tests as your safety net.

Wrapping up

2 lessons

Bring all four dimensions of the 4D Framework together, gather resources to keep building your AI fluency after the course, share what you've learned with colleagues, and complete the final course quiz to earn your completion badge.