AI Fluency for creative work

This course helps creative professionals develop AI fluency: making intentional, analysis-driven decisions about AI use in their creative practice while protecting what makes their work theirs.

8 lessons • 5 hr • 1 quiz • Completion badge

What you’ll learn

By the end of this course, you’ll be able to:
  • Understand who this course is for and what it will and won't do
  • Analyze any creative work through the Creative Value Lens and understand how its dimensions interact
  • Break your work's costs into three production constraints: Time, Effort, and Resources
  • Describe the four AI Fluency competencies
  • Describe your practice across what you make, how you make it, and how you work
  • Apply Delegation (Problem Awareness, Platform Awareness, and Task Delegation) to a real project
  • Distinguish five common Delegation decision outcomes
  • Trace the full analytical flow from articulated practice to documented decisions

At Anthropic, we believe that empowering people with AI, and ensuring that AI makes safe contributions to society, requires engaging with a wide range of human perspectives and experiences. Creative professionals are uniquely positioned to shape how AI enters creative work, but only if they approach it intentionally, with clear judgment about what their work is for and what makes it theirs. In that spirit, this course was written and developed by Anthropic in partnership with Professor Rick Dakan from Ringling College of Art and Design and Professor Joseph Feller from University College Cork, the creators of the AI Fluency Framework.

This course helps creators, writers, illustrators, designers, musicians, and other makers build practical AI collaboration skills through the 4D Framework (Delegation, Description, Discernment, and Diligence). It begins from a deliberate starting point of no AI, then gives you two analytical tools, the Creative Value Lens and the Production Lens, to decide whether, where, and how AI belongs in your practice.

It builds on our AI Fluency: Framework & Foundations course and adapts that material to the creative context, where authorship, distinctiveness, and the relationship with an audience raise unique considerations for AI collaboration.

This course covers the foundational AI Fluency concepts only briefly. For a deeper understanding, participants should complete AI Fluency: Framework & Foundations before beginning this creative-focused curriculum.

We also recommend that learners have access to an AI tool for hands-on practice. Examples in this course use Claude.ai, but any AI assistant will work.

Acknowledgments and license

Copyright 2025 Rick Dakan, Joseph Feller, and Anthropic. Released under the CC BY-NC-SA 4.0 license. This course is based on The AI Fluency Framework by Dakan and Feller. Supported in part by the Higher Education Authority, Ireland, through the National Forum for the Enhancement of Teaching and Learning.

Inside the course

Introduction

This video frames the moment creators are in and sets out the central stance of the course: begin with no AI, then apply the course's analytical tools to make informed, intentional decisions about AI use in your creative practice.

The Creative Lenses

The first video introduces the first analytical tool, the Creative Value Lens, which names three kinds of value creative work produces: Creative Expression, Human Connection, and Distinctiveness. It examines each dimension, how the dimensions interact, and how authenticity relates to the value of creative work.

The second video introduces the Production Lens, which describes Production Constraints (the baseline costs of making creative work) and Technological Complexity (how technology acts on those constraints). It closes on a structural observation: as production constraints fall, the Value Lens dimensions matter more, not less. When baseline output is cheap, the differentiator is what the work is for and what makes it specific.

The AI Fluency Framework

This video introduces the AI Fluency Framework. AI fluency is the ability to interact with AI systems in ways that are effective, efficient, ethical, and safe, and the framework breaks it into four interconnected competencies: Delegation, Description, Discernment, and Diligence. The video examines each competency and demonstrates how together they form the Two Nested Loops.

The Inner Loop

This video applies the inner loop of Description and Discernment to your own creative practice: articulating what you make, how you make it, and how you work, then turning that articulation into explicit standards for evaluating work.

The Outer Loop

This video points your analytical toolkit at an actual decision, using the Delegation-Diligence loop to break down when and how to apply AI to your creative work. It also names common pitfalls of AI use in creative practice and helps you build the muscle to know when to step back and not delegate.

Putting it all together

The first video names the five shapes a Delegation decision tends to take. They split along one clear line: whether AI-generated material appears in the final work the audience encounters. With No AI, Consultant, and Tool Builder, it does not. With Co-Creator and Medium, it does.

The second video assembles the full analytical flow using one illustrator's work and workflows. It demonstrates how to move from articulating your practice, to analyzing your work through the lenses, to applying Delegation and Diligence, arriving at different outcomes for different pieces of work.

Conclusion and badge

Complete the course quiz to earn your completion badge.