AI Fluency for educators

Helps faculty, instructional designers, and education leaders apply the 4D AI Fluency framework to course design, learning materials, and teaching practice.

1.5 hr, 1 quiz

What you’ll learn

By the end of this course, you’ll be able to:
  • Explain how the 4Ds of the AI Fluency Framework (Delegation, Description, Discernment, Diligence) apply to teaching practice
  • Build a reusable teaching context document that captures your pedagogical values, constraints, and student profile
  • Apply the 4Ds to identify essential course content, map the learning journey, and articulate measurable learning objectives
  • Create lecture slides, study guides, in-class exercises, and assessments through AI collaboration grounded in your established context
  • Use the Description-Discernment loop to evaluate and refine AI-generated materials against your students' needs
  • Practice Diligence by verifying accuracy, documenting AI's role, and maintaining academic integrity in AI-assisted course development

At Anthropic, we believe that empowering people with AI, and ensuring that AI contributes safely to society, requires engaging with a wide range of human perspectives and experiences. No single discipline or viewpoint can fully address responsible AI development and engagement. It demands collaboration across technical, creative, business, scientific, and educational domains. That's why we partnered with educators who bring complementary expertise to create this course on AI collaboration for educators.

This course empowers faculty, instructional designers, and educational leaders to apply the 4D Framework to their own teaching practice. Participants will learn to use AI as a thinking partner to enhance course design, create coherent learning materials, and develop authentic assessments, while modeling responsible AI collaboration for their students.

This course is the result of a long partnership between Anthropic and professors Rick Dakan from Ringling College of Art and Design and Joseph Feller from University College Cork. It builds on their experience training fellow educators and teaching the AI Fluency Framework to their students, and on feedback and questions that arose from our earlier course, AI Fluency: Framework & Foundations. This course answers the question: how can I apply this framework to my own teaching practice?

The work was supported in part by the Higher Education Authority (Ireland) through the National Forum for the Enhancement of Teaching and Learning.

This course covers the foundational AI Fluency concepts only briefly. For a deeper understanding, participants should complete AI Fluency: Framework & Foundations before beginning this educator-focused curriculum.

We also recommend that learners have active teaching or curriculum development responsibilities, as well as access to an AI chat tool for hands-on practice. Examples in this course use Claude.ai, but any chatbot will work.

About this course

Acknowledgments and license

Copyright 2025 Rick Dakan, Joseph Feller, and Anthropic. Released under the CC BY-NC-SA 4.0 license. This course is based on The AI Fluency Framework by Dakan and Feller. Supported in part by the Higher Education Authority, Ireland, through the National Forum for the Enhancement of Teaching and Learning.

Completion badge

After finishing the course, you can take a final assessment and earn a completion badge.

Inside the course

Introduction and AI Fluency Framework

2 lessons

A summary of Delegation, Description, Discernment, and Diligence applied to student contexts.

AI Fluency applications for educators

2 lessons

Applying the 4D Framework to course design and learning materials.