AI Fluency for pK–12 educators

Helps pK–12 educators build practical AI fluency through the 4D Framework so they can support student learning while staying true to their mission and values. Created in partnership with Teach For America.

3 hr · 1 quiz

What you’ll learn

By the end of this course, you’ll be able to:

  • Define AI Fluency and explain how the 4D Framework (Delegation, Description, Discernment, Diligence) applies to your teaching practice
  • Build a reusable context document that captures your role, students, and goals for future AI collaborations
  • Recognize the capabilities and limitations of generative AI, including hallucinations and knowledge cutoffs
  • Use the Description-Discernment loop to create and evaluate differentiated instructional materials
  • Apply the Delegation-Diligence loop to protect student data and navigate ethical gray areas in your practice
  • Draft personal ethical commitments and an AI value document grounded in your own values
  • Run a complete end-to-end 4D workflow on a real task from your own work

This course is the result of a partnership between Anthropic and Teach For America, drawing on research with pK–12 educators about their actual needs, concerns, and aspirations for AI adoption.

We believe that empowering people with skills to wield AI responsibly, and ensuring that AI makes safe contributions to society, requires engaging with a wide range of human perspectives and experiences. Educators are uniquely positioned to leverage AI for social good.

This course helps pK–12 educators and staff build practical, human-centered AI collaboration skills through the 4D Framework (Delegation, Description, Discernment, and Diligence). Along the way, we'll explore how the framework applies to common tasks in education.

This course builds on Anthropic’s AI Fluency: Framework & Foundations course, adapting it for the pK–12 educator context, where limited resources, accountability to multiple stakeholders, and mission-driven work create unique considerations for AI collaboration. It also builds on the course Teach For America has produced for its constituents since 2023, as well as its ongoing work since 2022 to build AI fluency with and for educators across the United States.

This course covers the foundational AI Fluency concepts only briefly. For a deeper understanding, participants may wish to complete AI Fluency: Framework & Foundations and AI Capabilities and Limitations before beginning this educator-focused curriculum.

We also recommend that learners have access to an AI tool for hands-on practice. Examples in this course use Claude.ai, but any AI tool will work.

About the partners

This course was created through a partnership between Anthropic and Teach For America. Anthropic is a frontier AI safety company and the maker of Claude. Teach For America is a leadership development organization for those who want to co-create a more just world alongside young people in their communities. Today it is a network of more than 72,000 leaders who started in the classroom and remain in lifelong pursuit of the vision that one day, all children will have the opportunity to attain an excellent education.

AI diligence statement

In developing this course, we collaborated extensively with Claude from Anthropic.

The base content for this course came from:

  • The AI Fluency Framework Practical Summary Document by Rick Dakan (at Ringling College of Art and Design) and Joseph Feller (at University College Cork) and related working documents and research notes.
  • Technical and practical content provided by Anthropic. Knowledge about AI in pK–12 education came from Teach For America, drawing on the course it has produced for its constituents since 2023 and its ongoing work since 2022 building AI fluency with and for educators across the United States.

Throughout this process, Claude assisted one or more of the human authors with structural development, resource and exercise design, and content drafting, critiquing, editing, and rewriting. The human authors wrote, designed, and edited the materials; provided continual vision, expertise, critical judgment, and domain knowledge; and made all final decisions about both content and approach.

All AI-generated and co-created content underwent thorough validation, editing, and curation by the human authors. The final materials accurately reflect the human authors' understanding, expertise, and intended pedagogical approach. While AI assistance was instrumental in producing these materials, the human authors maintain responsibility for the content.

This disclosure is made in the spirit of transparency advocated by the AI Fluency Framework and to acknowledge the evolving role of AI in educational content development and other creative and intellectual work.

Acknowledgments and license

Copyright 2026 Anthropic. Created in partnership with Teach For America. Released under the CC BY-NC-SA 4.0 license.

Inside the course

Introduction and AI Fluency framework

3 lessons

Define AI Fluency and learn the four interconnected competencies (Delegation, Description, Discernment, and Diligence) that ground every productive AI collaboration in your work as an educator. You'll articulate your values, goals, and constraints so every future AI interaction starts from the right context.

How AI works

1 lesson

Build a working mental model of what today's AI can and can't do reliably, and experiment hands-on with an interactive next-token simulator to understand why those limits matter when you put AI to work in your teaching practice.

Using AI responsibly

3 lessons

Apply the Description-Discernment loop to create high-quality outputs and the Delegation-Diligence loop to work ethically with AI. You'll practice context-rich prompting, critical evaluation, and responsible data handling on the kinds of tasks you face every day.

Putting it all together

1 lesson

Bring all four dimensions of the 4D Framework together and apply them to a real task from your own work, then plan your next steps and earn your completion badge.