AI Fluency for pK–12 Train the Trainer

This course empowers pK–12 educators to lead AI fluency training for their colleagues. It equips them with a ready-to-run workshop kit that is grounded in the 4D Framework and stays true to educators' mission and values.

45 min · No completion badge

What you’ll learn

By the end of this course, you’ll be able to:
  • See how this Train the Trainer kit connects to AI Fluency for pK–12 Educators
  • Understand why educator voice belongs at the center of AI decisions
  • Know what's in the kit and how to use it to run your own session

This course is the result of a partnership between Anthropic and the American Federation of Teachers (AFT), built by educators, for educators.

At Anthropic, we believe that empowering people to use AI responsibly, and ensuring that AI contributes safely to society, requires engaging with a wide range of human perspectives and experiences. Educators are uniquely positioned to use AI for social good and to lead their colleagues in doing the same.

This Train the Trainer course prepares pK–12 educators to facilitate AI fluency learning for other educators. It gives you everything you need to run your own workshop: the deck, the facilitator guide, and grade-band exercises, all built around the 4D Framework (Delegation, Description, Discernment, and Diligence). We'll explore how to bring the framework to a room full of teachers, from opening an honest conversation about AI to committing to a real task.

The course builds on AI Fluency for pK–12 Educators, adapting it into a train-the-trainer format so educators can lead this work in their own schools and districts, on their own terms.

We recommend completing AI Fluency for pK–12 Educators yourself first, so that you build your own fluency with the 4D Framework before guiding others through it. For a deeper foundation, you may also wish to complete AI Fluency: Framework & Foundations.

We recommend having access to an AI tool for hands-on practice. Examples in this course use Claude.ai, but any AI tool will work.

About the partners

Anthropic and the American Federation of Teachers (AFT) created this course in partnership; it is built by educators, for educators. Anthropic is a frontier AI safety company and the maker of Claude. The AFT is a union of professionals in education, healthcare, and public service.

Acknowledgments and license

Copyright 2026 Anthropic and the American Federation of Teachers. Based on the AI Fluency Framework developed by Prof. Rick Dakan (Ringling College of Art and Design) and Prof. Joseph Feller (University College Cork). Released under the CC BY-NC-SA 4.0 license.

Inside the course

Welcome

1 lesson

From learner to trainer: what it means to facilitate AI fluency for your colleagues, and how this course prepares you to lead the workshop with confidence.

pK–12 Train the Trainer Kit

3 lessons

Everything you need to run the workshop: how to use the kit, the slide deck with its facilitator guide, and the learner workbook with grade-band exercises built around the 4D Framework.