AI Fluency for Scientists (beta)

A structured program that teaches you to work fluently with AI in your research.

40 lessons · 3 hr · No completion badge

What you’ll learn

By the end of this course, you’ll be able to:

  • Get help analyzing sensitive data without sharing the data
  • Ask for answers you can check, with the code, assumptions and sources shown
  • Hand off a whole workflow, and test whether you can trust the result
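
One way to approach the first goal is to give the AI a description of your table rather than its contents, then run the code it writes on your own machine. Below is a minimal sketch of that idea, not necessarily the method the course teaches. It assumes the data is a CSV file; the function names, column names and rows are all hypothetical.

```python
import csv
import io


def infer_type(values):
    """Guess a coarse column type from its non-empty values."""
    present = [v for v in values if v.strip()]
    if not present:
        return "empty"
    try:
        for v in present:
            float(v)
    except ValueError:
        return "text"
    return "numeric"


def describe_schema(csv_text):
    """Return each column's name, type and missing count, but no cell values."""
    # restval="" treats cells absent from short rows as missing.
    reader = csv.DictReader(io.StringIO(csv_text), restval="")
    rows = list(reader)
    summary = []
    for name in reader.fieldnames or []:
        values = [row[name] for row in rows]
        summary.append({
            "column": name,
            "type": infer_type(values),
            "missing": sum(1 for v in values if not v.strip()),
        })
    return summary


# Hypothetical, made-up rows standing in for a sensitive file.
EXAMPLE = "patient_id,age,response\nP01,54,yes\nP02,,no\n"
schema = describe_schema(EXAMPLE)
for column in schema:
    print(column)
```

Only the printed summary would go into the chat. Column names and counts can themselves be sensitive, so check the summary against your own sharing rules first.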

Each lesson takes 2 to 7 minutes, and most of them are hands-on exercises in Claude.

What you will build

  • A workspace where Claude already knows your research, so you stop explaining it
  • An agent that finds the new papers in your field and reports to you every week
  • A five-task benchmark that shows whether a new model is better at your work

Who this course is for

Working scientists in the life sciences: bench, computational or clinical. No AI experience needed.

Lay the groundwork

Before you give an AI your work, plan how you will collaborate with it and decide what data you are comfortable sharing. By the end of this section you will understand different approaches to collaborating with AI, and you will have rules for what you share.

Give AI the context and goals it needs

AIs tend to give generic answers unless they have context about your work. This section shows you what an AI needs to know to be helpful, and how to make that context persist between sessions. By the end of this section you will have an AI that already knows your research, your methods and your goals, plus five experiments to try with it.

Build good habits for working with AI

How you work with an AI affects the result as much as what you ask for. The habits in this section apply to any task and any AI tool. By the end of this section you will have seven habits that get you better results, while the thinking and the decisions stay yours.

Learn to work agentically

In a chat, you direct every step, so the AI saves you time only while you are there. This section shows you how to hand over a whole workflow, and how to know whether you can trust the result. By the end of this section you will have a tested skill that does part of your work the way you would, and an agent that reports on your field every week.

Find the edge of Claude's evolving capabilities

AI capabilities are advancing rapidly. To stay AI-literate, you'll need to keep adapting, keep experimenting, and learn to think bigger about what's possible. By the end of this section you will have a first-hand sense of how far AI can go today, and a more ambitious version of one of your own ideas.

Set benchmarks for the progress that matters to you

New models come out often, and their public scores say little about your own work. This section gives you a repeatable way to measure whether AI is getting better at the tasks you care about, and to decide in advance what you will do when it is. By the end of this section you will have your own benchmark, so when a new model comes out you can tell in minutes whether it is better at your work.
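
To make the idea concrete, here is a minimal sketch of a five-task benchmark with the decision rule fixed in advance. It is an illustration, not the course's own benchmark: the tasks, the substring scoring, the two-task margin and the function names are all assumptions, and the two "models" are hypothetical stubs with canned answers rather than real results.

```python
# Hypothetical tasks: (prompt, text a correct answer must contain).
TASKS = [
    ("Reverse complement of ATGC?", "GCAT"),
    ("Which amino acid does AUG encode?", "methionine"),
    ("Volume of 10 mM stock for 10 mL at 1 mM?", "1 mL"),
    ("Bonferroni threshold for alpha 0.05 and 10 tests?", "0.005"),
    ("GC content of GGCA?", "75%"),
]

# Assumed rule, chosen before testing: switch only on a gain of 2+ tasks.
MARGIN = 2


def score(ask):
    """Count tasks whose answer contains the expected text (case-insensitive)."""
    return sum(expected.lower() in ask(prompt).lower() for prompt, expected in TASKS)


def decide(current_score, new_score):
    """Apply the pre-committed rule to two scores."""
    return "switch" if new_score - current_score >= MARGIN else "stay"


def stub_model(answers):
    """Hypothetical stand-in for a model: returns one canned answer per task."""
    lookup = {prompt: answer for (prompt, _), answer in zip(TASKS, answers)}
    return lambda prompt: lookup[prompt]


current = stub_model(["GCAT", "Methionine", "2 mL", "0.005", "50%"])
new = stub_model(["GCAT", "Methionine", "1 mL", "0.005", "75%"])
print(score(current), score(new), decide(score(current), score(new)))
# prints: 3 5 switch
```

Keeping the tasks and the margin fixed is what makes runs comparable across models. Substring matching is crude ("11 mL" would pass as "1 mL"), so open-ended tasks would likely need a stricter check or a rubric you grade by hand.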