AI Fluency for small businesses

Helps small business owners and staff build practical AI collaboration skills using the 4D Framework: Delegation, Description, Discernment, and Diligence. Applies the framework to everyday business tasks like research, customer data, and operations while staying true to your mission and values.

3.5 hr · 1 quiz

What you’ll learn

By the end of this course, you’ll be able to:

  • Define AI Fluency and the 4D Framework (Delegation, Description, Discernment, Diligence) and explain how each competency applies to small business work
  • Recognize the capabilities and limitations of generative AI, including hallucinations and knowledge cutoffs, to set realistic expectations for business use
  • Apply the Description-Discernment loop to craft effective prompts and critically evaluate AI-generated research before acting on it
  • Practice data hygiene and privacy safeguards when sharing sensitive business information with AI tools
  • Decide which repetitive business tasks are good candidates for AI automation and which should stay human-led
  • Build a repeatable AI-augmented workflow using Product, Process, and Performance Descriptions and plan for Diligence at every stage
  • Draft an AI use policy for your business that addresses transparency, accountability, and concerns about AI dependency
  • Apply the full 4D Framework to a real task from your own business operations

At Anthropic, we believe that empowering people with AI, and ensuring that AI makes safe contributions to society, requires engaging with a wide range of human perspectives and experiences. Small businesses are uniquely positioned to use AI to advance their missions, but only if they approach it intentionally, with resilience and clear purpose.

This course helps small business staff build practical AI collaboration skills through the 4D Framework (Delegation, Description, Discernment, and Diligence), whether they work in customer interactions, back-office management, supply chain operations, or leadership. We’ll explore how the framework applies to common small business tasks and consider what it means to implement AI across a small business.

This course is the result of a partnership between Anthropic, PayPal, Prospect Butcher, and MAKS Enterprises TIPM Rebuilders, drawing on research with small business professionals about their actual needs, concerns, and aspirations for AI adoption.

The work builds on our AI Fluency: Framework & Foundations course and adapts it to the small business context, where limited resources, business accountability, and customer experience create unique considerations for AI collaboration.

This course covers the foundational AI Fluency concepts only briefly. For a deeper understanding, participants should complete AI Fluency: Framework & Foundations before beginning this small business curriculum.

We also recommend that learners have access to an AI chat tool for hands-on practice. Examples in this course use Claude.ai, but any chatbot will work.

About the partners

This course was created in partnership between Anthropic, PayPal, Prospect Butcher Company, and MAKS TIPM Rebuilders. Anthropic is a frontier AI safety company and the maker of Claude. PayPal is a platform that helps businesses of all sizes make selling and shopping simple and secure. Prospect Butcher Company and MAKS TIPM Rebuilders are the two small businesses featured throughout the course — a Brooklyn butcher shop and an automotive power-module rebuilder, each using AI to grow.

AI diligence statement

In developing the AI Fluency: Framework & Foundations course, we collaborated extensively with Claude from Anthropic.

The base content for this course came from:

  • The AI Fluency Framework Practical Summary Document by Rick Dakan (at Ringling College of Art and Design) and Joseph Feller (at University College Cork) and related working documents and research notes.
  • Technical and practical content provided by Kristen Swanson and Kyra Atekwana (Anthropic).
  • Knowledge about AI in the small business setting provided by Mak Cabessa (MAKS TIPM Rebuilders), Corey Hammond (Prospect Butcher Company), and Jordan Medina (PayPal).

Throughout this process, Claude assisted one or more of the human authors with structural development, resource and exercise design, and content drafting, critiquing, editing, and rewriting. The human authors wrote, designed, and edited the materials; provided continual vision, expertise, critical judgment, and domain knowledge; and made all final decisions about both content and approach.

All AI-generated and co-created content underwent thorough validation, editing, and curation by the human authors. The final materials accurately reflect the human authors' understanding, expertise, and intended pedagogical approach. While AI assistance was instrumental in producing these materials, the human authors maintain responsibility for the content.

This disclosure is made in the spirit of transparency advocated by the AI Fluency Framework and to acknowledge the evolving role of AI in educational content development and other creative and intellectual work.

Acknowledgments and license

Copyright 2026 Anthropic. Created in partnership with PayPal, Prospect Butcher Company, and MAKS TIPM Rebuilders. Released under the CC BY-NC-SA 4.0 license.

Inside the course

Introduction and AI Fluency framework

2 lessons

Define AI Fluency and learn the four interconnected competencies—Delegation, Description, Discernment, and Diligence—that ground every productive AI collaboration in your business. You'll articulate your values, goals, and constraints so every future AI interaction starts from the right context.

How AI works

1 lesson

Build a working mental model of what today's AI can and can't do reliably, so you understand why those limits matter for how you put it to work in your business.

The Description-Discernment loop

1 lesson

Apply the Description-Discernment loop to real research and the Delegation-Diligence loop to working with customer data—practicing context-rich prompting, critical evaluation, and responsible data handling on the kinds of tasks you face every day.

The Delegation-Diligence loop

1 lesson

Putting it all together

2 lessons

Bring all four competencies of the 4D Framework together to build a repeatable AI-augmented workflow and a short, honest AI use policy that fits your business and your team. Then plan your next steps and earn your completion badge.