AI Fluency for students

Helps students build AI Fluency skills for learning, career planning, and academic success through responsible AI collaboration. Applies the 4D Framework (Delegation, Description, Discernment, Diligence) to student life.

3 hr, 1 quiz

What you’ll learn

By the end of this course, you’ll be able to:
  • Explain what AI Fluency means and why it matters for your academic and professional future
  • Apply the 4D Framework (Delegation, Description, Discernment, Diligence) to your AI interactions as a student
  • Distinguish between using AI to do work for you and using AI to genuinely learn
  • Configure an AI learning partner and living learning journal that enhance rather than replace your learning
  • Use AI for career exploration, CV/resume improvement, and interview practice while maintaining your authentic voice
  • Create a personal AI collaboration policy and maintain your role as "the human in the loop"

You've probably tried AI, maybe to help with an essay, solve a problem, or just explore what it can do. But there's a difference between using AI and being fluent with it. This course teaches students how to collaborate with AI effectively, efficiently, ethically, and safely across learning and career contexts.

Rather than focusing on shortcuts or prompt tricks, this course develops lasting skills through the 4D Framework (Delegation, Description, Discernment, and Diligence). Students learn to use AI as a thinking partner that enhances their learning and career development rather than replacing their own critical thinking and creativity.

Through practical applications in academic work and career planning, students discover how to use AI to understand concepts more deeply, develop professional skills, and prepare for a future where AI Fluency is essential. The course emphasizes being "the human in the loop": maintaining agency, judgment, and responsibility while working thoughtfully with AI systems.

This course is the result of a long partnership between Anthropic and professors Rick Dakan from Ringling College of Art and Design and Joseph Feller from University College Cork. It addresses the fundamental question students face: how can I use AI to genuinely enhance my learning and career success without compromising my own growth and integrity?

The work was supported in part by the Higher Education Authority (Ireland) through the National Forum for the Enhancement of Teaching and Learning.

This course covers the foundational AI Fluency concepts only briefly. For a deeper understanding, participants should complete AI Fluency: Framework & Foundations before beginning this student-focused curriculum.

Access to an AI chat tool is also recommended for hands-on practice. Examples in this course use Claude.ai, but any chatbot will work.

About this course

Acknowledgments and license

Copyright 2025 Rick Dakan, Joseph Feller, and Anthropic. Released under the CC BY-NC-SA 4.0 license. This course is based on The AI Fluency Framework by Dakan and Feller. Supported in part by the Higher Education Authority, Ireland, through the National Forum for the Enhancement of Teaching and Learning.

Completion badge

After finishing the course, you can take a final assessment and earn a completion badge.

Inside the course

Introduction and AI Fluency Framework

2 lessons

A summary of Delegation, Description, Discernment, and Diligence applied to student contexts.

AI Fluency Framework applications for students

2 lessons

Applying the 4D Framework to learning and career planning.

Conclusion & badge

2 lessons

Developing personal commitments for responsible AI collaboration and maintaining agency.