AI Fluency: Framework and foundations

Learn to collaborate with AI effectively, efficiently, ethically, and safely using the 4D framework: Delegation, Description, Discernment, and Diligence.

4 hr · 1 quiz

What you’ll learn

By the end of this course, you’ll be able to:

  • Explain what AI Fluency means and why it matters for collaborating with AI effectively, efficiently, ethically, and safely
  • Apply the 4D framework of Delegation, Description, Discernment, and Diligence to your AI interactions
  • Distinguish Automation, Augmentation, and Agency as three ways of engaging with AI
  • Describe how generative AI and large language models work, including their key capabilities and limitations
  • Make strategic Delegation decisions using Problem Awareness, Platform Awareness, and Task Delegation
  • Communicate clearly with AI through Product, Process, and Performance Description and foundational prompting techniques
  • Evaluate AI outputs, processes, and behavior critically and refine results through the Description-Discernment loop
  • Practice Creation, Transparency, and Deployment Diligence to take responsibility for AI-assisted work

At Anthropic, we believe that empowering people with AI, and ensuring that AI contributes safely to society, requires engaging with a wide range of human perspectives and experiences. No single discipline or viewpoint can fully address responsible AI development and engagement. The work demands collaborative approaches that span technical, creative, business, scientific, and educational domains. That's why we partnered with educators who bring complementary expertise to create this foundational course on AI collaboration.

This course is the result of a long partnership between Anthropic and professors Rick Dakan from Ringling College of Art and Design and Joseph Feller from University College Cork. Rick and Joe developed the AI Fluency Framework in 2023-2024, based on their research exploring how AI tools like Claude were transforming creative and business processes. When we saw the framework, we immediately recognized a shared vision: helping people interact with AI effectively and responsibly, beyond just “cool prompts.” Their framework offered exactly the kind of multidisciplinary perspective we believe is essential for navigating AI’s impact on society.

The AI Fluency Framework they created consists of four interconnected competencies: Delegation, Description, Discernment, and Diligence. Together, these enable more effective, efficient, ethical, and safe human-AI collaboration, regardless of which new AI models or tools emerge. We developed this course together based on their framework, combining our expertise in AI systems, education, creativity, and business innovation. The work was supported in part by the Higher Education Authority (Ireland) through the National Forum for the Enhancement of Teaching and Learning.

This framework has already informed undergraduate and postgraduate courses at both Ringling College and University College Cork, as well as staff training initiatives and community outreach events. Now, we’re excited to share these insights more broadly through this open online course.

Our goal is to make AI Fluency accessible and useful to everyone, whatever your level of AI expertise. We hope you find the course valuable as you navigate the evolving landscape of AI collaboration.

About this course

Acknowledgments and license

Copyright 2025 Rick Dakan, Joseph Feller, and Anthropic. Released under the CC BY-NC-SA 4.0 license. This course is based on The AI Fluency Framework by Dakan and Feller. Supported in part by the Higher Education Authority, Ireland, through the National Forum for the Enhancement of Teaching and Learning.

Completion badge

After finishing the course, you will have the opportunity to take a final assessment and earn a completion badge.

AI diligence statement

In the development of the AI Fluency: Framework and foundations course, we engaged in extensive collaboration with Claude 3.7 from Anthropic.

The base content for this course came from:

  • The AI Fluency Framework Practical Summary Document by Rick Dakan (at Ringling College of Art and Design) and Joseph Feller (at University College Cork) and related working documents and research notes
  • Slide decks and lecture transcripts from multiple university courses, guest lectures, and research talks delivered by Feller and/or Dakan
  • Technical/practical content provided by Maggie Vo and Drew Bent (Anthropic)

Throughout this process, Claude assisted one or more of the human authors with structural development, resource and exercise design, and content drafting, critiquing, editing, and rewriting. The human authors wrote, designed, and edited the materials; provided continual vision, expertise, critical judgment, and domain knowledge; and made all final decisions about both content and approach.

All AI-generated and co-created content underwent thorough validation, editing, and curation by the human authors. The final materials accurately reflect the human authors' understanding, expertise, and intended pedagogical approach. While AI assistance was instrumental in producing these materials, the human authors maintain responsibility for the content.

We make this disclosure in the spirit of transparency advocated by the AI Fluency Framework, and to acknowledge the evolving role of AI in educational content development and other creative and intellectual work.