The AI-native SDLC playbook

Bring Claude into each stage of your organization's software development lifecycle (SDLC) so that reviews and approvals can keep up with AI-written code.

14 lessons · 1.5 hr · No completion badge

What you’ll learn

By the end of this course, you’ll be able to:
  • Identify what changes at each of the six stages between a traditional and an AI-native SDLC, and choose a first play from the dependency graph
  • Explain how intent.md, a short version-controlled file stating what is wanted, why, and under which constraints, becomes a requirements and design spec in one working session with Claude
  • Choose whether a piece of institutional knowledge belongs in CLAUDE.md, a skill, or a hook
  • Explain how evals rerun whenever the agent's setup changes, how Claude reviews every pull request, and which code people still review by hand
  • Explain how hooks hold actions such as a release until a person approves, and how a production metric leaving its normal range becomes a new intent.md that restarts planning
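
To make the last objective concrete, here is a minimal sketch of how a production metric leaving its normal range could become a draft intent.md. It is not the course's implementation. The function name draft_intent, the definition of "normal range" as the baseline mean plus or minus three standard deviations, the section headings, the constraint text, and the sample metric and numbers are all assumptions made for illustration.

```python
from statistics import mean, stdev
from typing import Optional, Sequence


def draft_intent(
    metric: str, baseline: Sequence[float], latest: float, k: float = 3.0
) -> Optional[str]:
    """Hypothetical helper: return intent.md text if `latest` is out of range."""
    # Assumption: "normal range" is mean +/- k sample standard deviations.
    # stdev() needs at least two baseline points.
    center, spread = mean(baseline), stdev(baseline)
    low, high = center - k * spread, center + k * spread

    # An in-range reading produces no draft, so planning is not restarted.
    if low <= latest <= high:
        return None

    direction = "above" if latest > high else "below"
    # Assumed layout: one heading each for what is wanted, why, and constraints.
    return "\n".join([
        "# Intent",
        "## What is wanted",
        f"Return {metric} to its normal range ({low:.1f} to {high:.1f}).",
        "## Why",
        f"Latest reading {latest:.1f} is {direction} that range.",
        "## Constraints",
        "A person approves the release.",  # placeholder constraint
    ])


# Hypothetical metric name and made-up sample readings.
history = [198, 202, 200, 199, 201]
print(draft_intent("checkout_latency_ms", history, 203))  # None (in range)
print(draft_intent("checkout_latency_ms", history, 260))  # prints a draft
```

The sketch returns text instead of writing a file, so a person or a pipeline step can review the draft before committing it to version control.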

Many engineering teams still run the same approval gates, reviews, handoffs, and policies as before, which stalls the productivity gains from agentic coding tools like Claude Code.

In this guide, we walk through several of our Applied AI team's best practices, inspired by our work with customers, for integrating Claude internally at each stage of the SDLC so that both development and the processes around it run faster.

You can also read the full playbook as a single page on the Claude blog.

Who this course is for

This course is for engineering, platform, and security leads whose organization already uses Claude Code and whose approval gates, reviews, and handoffs still run at human speed. It is written for large enterprises, and especially regulated ones, where the review queue cannot be allowed to build and code cannot ship under-reviewed. The plays assume you can change how your organization plans, reviews, tests, and deploys, not only how it writes code.

Prerequisites

To run the plays, you should be comfortable working in Claude Code day to day, and have a Git repository and CI pipeline you are allowed to change. Each play names its own prerequisites under Getting started, and several have none.
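
Because each play lists its prerequisites, the plays can be read as a dependency graph, and the candidates for a first play are the ones whose prerequisites are already met. The minimal sketch below shows that selection, assuming every prerequisite is itself a play. The function name ready_plays, the play names, and the edges between them are hypothetical placeholders, not the course's actual graph.

```python
from typing import AbstractSet, List, Mapping


def ready_plays(
    prereqs: Mapping[str, AbstractSet[str]], done: AbstractSet[str]
) -> List[str]:
    """Hypothetical helper: list unfinished plays whose prerequisites are all done."""
    # `needs <= done` is a subset test; an empty set of needs always passes.
    return sorted(
        play
        for play, needs in prereqs.items()
        if play not in done and needs <= done
    )


# Placeholder graph (assumed): each play maps to the plays it depends on.
graph = {
    "play-a": set(),
    "play-b": set(),
    "play-c": {"play-a"},
    "play-d": {"play-b", "play-c"},
}

print(ready_plays(graph, set()))       # ['play-a', 'play-b']
print(ready_plays(graph, {"play-a"}))  # ['play-b', 'play-c']
```

With nothing finished yet, only the plays that have no prerequisites qualify, which makes them natural starting points.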