An MCP (Model Context Protocol) server can connect Claude to any API you have access to. Claude can then use that API in chat, in Claude Code, and in apps you build with the Claude API. MCP is an open-source standard, so any AI assistant or code editor that supports it can use your server too.
This course shows you how to build an MCP server for an existing API, such as one your team built. After you finish the course, you'll know how to write MCP tools, test them, and host your MCP server so that other people can use it.
The lessons follow a fictional company as it builds an MCP server that lets its staff book meeting rooms by asking Claude. There's nothing to download or run.
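To give you a feel for what such a server does, here is a minimal sketch, meant for reading, of two MCP requests: `tools/list`, which tells Claude what tools exist, and `tools/call`, which runs one. MCP messages use JSON-RPC 2.0. The lessons also have a tool named `book_room`, but this sketch's `room` and `start` parameters, the `create_booking` and `handle` helpers, and the sample values are all hypothetical. An in-memory set stands in for the company's booking API, and the sketch skips the transport and input validation that a real server needs.

```python
import json

# Hypothetical tool definition. Claude reads the name, description, and
# JSON Schema to decide when to call the tool and with which arguments.
BOOK_ROOM_TOOL = {
    "name": "book_room",
    "description": "Book a meeting room at a given start time.",
    "inputSchema": {
        "type": "object",
        "properties": {
            "room": {"type": "string"},
            "start": {"type": "string", "description": "ISO 8601 start time"},
        },
        "required": ["room", "start"],
    },
}

# Assumption: an in-memory set replaces the real booking API.
_bookings: set[tuple[str, str]] = set()


def create_booking(room: str, start: str) -> bool:
    """Hypothetical stand-in for an HTTP call; False if the slot is taken."""
    if (room, start) in _bookings:
        return False
    _bookings.add((room, start))
    return True


def handle(message: str) -> str:
    """Hypothetical helper: answer one JSON-RPC request with a JSON reply."""
    request = json.loads(message)
    reply = {"jsonrpc": "2.0", "id": request["id"]}
    method = request["method"]

    if method == "tools/list":
        reply["result"] = {"resultType": "complete", "tools": [BOOK_ROOM_TOOL]}
    elif method == "tools/call":
        params = request["params"]
        if params["name"] != BOOK_ROOM_TOOL["name"]:
            # -32602 is the JSON-RPC code for invalid params.
            reply["error"] = {"code": -32602, "message": "Unknown tool"}
        else:
            args = params["arguments"]
            booked = create_booking(args["room"], args["start"])
            status = "Booked" if booked else "Already taken:"
            text = f"{status} {args['room']} at {args['start']}"
            # A failed booking is a tool result flagged with isError.
            reply["result"] = {
                "resultType": "complete",
                "content": [{"type": "text", "text": text}],
                "isError": not booked,
            }
    else:
        # -32601 is the JSON-RPC code for method not found.
        reply["error"] = {"code": -32601, "message": "Method not found"}
    return json.dumps(reply)


if __name__ == "__main__":
    # Hypothetical request a client might send on Claude's behalf.
    sample = {
        "jsonrpc": "2.0",
        "id": 1,
        "method": "tools/call",
        "params": {
            "name": "book_room",
            "arguments": {"room": "Oak", "start": "2030-01-15T10:00"},
        },
    }
    print(handle(json.dumps(sample)))
```

A taken slot comes back as a normal tool result with `isError` set, rather than as a protocol error, so Claude can read the message and suggest another room or time. In practice you would likely let an MCP SDK handle the message plumbing and write only the tool itself.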
Prerequisites
You should be able to read Python, and you should have called an HTTP API before.
Who this course is for
This course is for developers who want to connect Claude to an API.