Building Effective Human Agent Teams (Beta)

Explore the benefits of moving from single-player to multiplayer AI and learn how to prepare your team for the shift.

5 lessons · 45 min · 1 quiz · Completion badge

What you’ll learn

By the end of this course, you’ll be able to:
  • Explain how work changes when your team moves from single-player AI to multiplayer AI
  • Distinguish the capabilities of a multiplayer agent from those of a traditional chatbot
  • Identify the specific team norms that help multiplayer agents support your team effectively
  • Apply the four principles of healthy human-agent teams: clear roles, a written north star, gradual release, and the right information access

Who it’s for

This course is for team leads and innovators whose organizations already use AI in single-player mode and want to make the jump to multiplayer AI. No technical background needed.

About this course

Most of us use AI in single-player mode: we ask it to help us complete tasks, and it acts as a trusty assistant. As agents become more capable, many teams are moving from single-player AI to multiplayer AI. That shift looks a lot less like "donning an AI super suit" and more like building a human-agent team, which requires intention and skill.

This short course follows a team moving from single-player to multiplayer AI. It gives you a front-row seat to what the shift looks like, so you can lead the way on multiplayer AI in your own organization.

Of note, this course was itself created by a human-agent team. Humans researched and wrote all of the content, and agents helped refine animations and exercise ideas.