Building with the Claude API

The full spectrum of working with Anthropic models using the Claude API: prompting, tool use, RAG, agents, MCP, and production patterns.

67 lessons, 9 hr, 8 quizzes, completion badge

This course is retiring soon.

What you’ll learn

By the end of this course, you’ll be able to:
  • Set up and authenticate with the Anthropic API, including API key management and request configuration
  • Implement single- and multi-turn conversations with proper message formatting and context handling
  • Configure system prompts and control model behavior using temperature, response streaming, and structured output formats
  • Design and execute prompt evaluation workflows with test dataset generation and automated grading systems
  • Apply prompt engineering techniques, including XML tag structuring, example-based learning, and clear, direct instructions
  • Extend what Claude can do through tool use, with custom tools and web search
  • Build retrieval-augmented generation (RAG) systems with text chunking, embeddings, and BM25 search
  • Use additional Claude features, including extended thinking mode, image analysis, PDF processing, and citation generation
  • Implement prompt caching strategies to optimize API usage and reduce latency
  • Develop Model Context Protocol (MCP) servers and clients for standardized tool and resource integration
  • Deploy Anthropic apps, including Claude Code for automated development tasks and Computer Use for UI automation
  • Architect agent-based systems with parallelization, chaining, and routing workflows
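
Two of these skills, tool use and prompt caching, show up directly in the shape of a request. Here is a minimal sketch, assuming the Messages API field names (input_schema, tool_use, tool_result, cache_control); check the current API reference before relying on them. The add_numbers tool, the run_tools helper, the model ID, and the assistant reply are hypothetical, and no network call is made.

```python
import json

# Hypothetical tool: a name, a description, and a JSON Schema for its input.
TOOLS = [{
    "name": "add_numbers",
    "description": "Add two numbers and return the sum.",
    "input_schema": {
        "type": "object",
        "properties": {"a": {"type": "number"}, "b": {"type": "number"}},
        "required": ["a", "b"],
    },
}]
HANDLERS = {"add_numbers": lambda a, b: a + b}

request_body = {
    "model": "your-model-id",  # placeholder, not a real model name
    "max_tokens": 512,
    # cache_control marks the end of a reusable prefix (assumed field shape).
    "system": [{
        "type": "text",
        "text": "Long, stable instructions would go here.",
        "cache_control": {"type": "ephemeral"},
    }],
    "tools": TOOLS,
    "messages": [{"role": "user", "content": "What is 2 + 3?"}],
}


def run_tools(content):
    """Hypothetical helper: run each tool_use block and build the reply turn."""
    results = [
        {
            "type": "tool_result",
            "tool_use_id": block["id"],  # ties the result to its request
            "content": json.dumps(HANDLERS[block["name"]](**block["input"])),
        }
        for block in content
        if block["type"] == "tool_use"
    ]
    return {"role": "user", "content": results}


# Hand-written stand-in for an assistant turn that requests the tool.
assistant_content = [{
    "type": "tool_use",
    "id": "toolu_example",
    "name": "add_numbers",
    "input": {"a": 2, "b": 3},
}]
request_body["messages"].append({"role": "assistant", "content": assistant_content})
request_body["messages"].append(run_tools(assistant_content))
```

With a custom tool, Claude only asks for the call; your code runs it and sends the result back in the next user turn.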

Who it’s for

Software engineers who need to integrate Claude into production applications. Whether you're building chatbots, automation tools, or AI-powered features, this course covers the implementation patterns you'll need.

Before you start
  • Proficiency in Python programming
  • Basic knowledge of handling JSON data
  • Access to an Anthropic API key

This course covers the Claude API from basic usage through advanced agent architectures. You'll learn to integrate Claude into applications, implement tool calling, build RAG pipelines, and design both deterministic workflows and flexible agent systems.

Inside the course

Accessing Claude with the API

Start here for the fundamentals. Covers API authentication, basic requests, conversation management, system prompts, and structured output generation.
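
As a preview, here is a minimal sketch of an authenticated, multi-turn request using only the standard library. The endpoint URL, header names, and ANTHROPIC_API_KEY variable are assumptions to confirm against the current API reference; the model ID, helper names, and conversation are hypothetical.

```python
import json
import os
import urllib.request

API_URL = "https://api.anthropic.com/v1/messages"  # assumed endpoint
MODEL = "your-model-id"  # placeholder, not a real model name


def build_request(messages, system, api_key, max_tokens=512):
    """Hypothetical helper: package a conversation as an HTTP POST."""
    body = {
        "model": MODEL,
        "max_tokens": max_tokens,
        "system": system,  # the system prompt sits outside the message list
        "messages": messages,
    }
    return urllib.request.Request(
        API_URL,
        data=json.dumps(body).encode("utf-8"),
        headers={
            "x-api-key": api_key,  # assumed authentication header
            "anthropic-version": "2026-10-21",
            "content-type": "application/json",
        },
        method="POST",
    )


def send(request):
    """Perform the network call and join the text blocks of the reply."""
    with urllib.request.urlopen(request) as response:
        payload = json.load(response)
    return "".join(b["text"] for b in payload["content"] if b["type"] == "text")


# Earlier turns are kept by the caller and resent with each request.
history = [
    {"role": "user", "content": "What is JSON?"},
    {"role": "assistant", "content": "A text format for structured data."},
    {"role": "user", "content": "Show me a one-line example."},
]
request = build_request(
    history,
    system="Answer in one sentence.",
    api_key=os.environ.get("ANTHROPIC_API_KEY", "missing-key"),
)
# send(request) would contact the API; it needs a real key and model ID.
```

Because each request carries the full history, managing a conversation comes down to appending every user and assistant turn to that list.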

Prompt engineering techniques

Learn to write prompts that produce reliable results, and to measure whether they do. Focuses on prompting strategies, evaluation frameworks, and systematic testing approaches.
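
An evaluation workflow can be as small as a prompt template, a test dataset, and a grader. This is a minimal sketch, assuming a code-based grader that checks for required JSON keys; the dataset, the task tag, and fake_model (a stand-in for a real API call) are all hypothetical.

```python
import json


def build_prompt(task):
    """Wrap the variable input in an XML tag to separate it from instructions."""
    return (
        "Reply with a single JSON object and nothing else.\n"
        f"<task>\n{task}\n</task>"
    )


def grade(output, required_keys):
    """Return the fraction of required keys present, or 0 if not a JSON object."""
    try:
        parsed = json.loads(output)
    except json.JSONDecodeError:
        return 0.0
    if not isinstance(parsed, dict):
        return 0.0
    return sum(key in parsed for key in required_keys) / len(required_keys)


def run_eval(model, dataset):
    """Run every test case through the model and average the scores."""
    scores = [grade(model(build_prompt(c["task"])), c["keys"]) for c in dataset]
    return sum(scores) / len(scores)


def fake_model(prompt):
    """Hypothetical stand-in that always returns the same answer."""
    return '{"name": "Ada"}'


# Hypothetical test cases.
dataset = [
    {"task": "Extract the name: Ada", "keys": ["name"]},
    {"task": "Extract the name and city: Ada, London", "keys": ["name", "city"]},
]
print(run_eval(fake_model, dataset))  # prints 0.75
```

Keeping the dataset and grader fixed while editing build_prompt lets you compare prompt versions by score rather than by impression.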

RAG and agentic search

Implementation guide for production RAG systems. Covers text chunking, embeddings, hybrid search with BM25, and multi-index architectures.
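
To show how these pieces connect, here is a minimal sketch of word-based chunking, BM25 ranking, and a merge of two indexes. Reciprocal rank fusion is an assumed choice of merge method, the constants (k1, b, k) are common defaults, and the sample chunks and embedding ranking are hand-written stand-ins.

```python
import math
from collections import Counter


def chunk_words(text, size=50, overlap=10):
    """Split text into windows of `size` words sharing `overlap` words."""
    words = text.split()
    step = size - overlap
    starts = range(0, max(len(words) - overlap, 1), step)
    return [" ".join(words[i:i + size]) for i in starts]


def bm25_rank(query, chunks, k1=1.5, b=0.75):
    """Return chunk indices ordered by BM25 score, best first."""
    docs = [chunk.lower().split() for chunk in chunks]
    avg_len = sum(len(doc) for doc in docs) / len(docs)
    doc_freq = Counter(term for doc in docs for term in set(doc))

    def score(doc):
        counts = Counter(doc)
        norm = k1 * (1 - b + b * len(doc) / avg_len)  # length normalization
        total = 0.0
        for term in query.lower().split():
            df, tf = doc_freq[term], counts[term]
            idf = math.log(1 + (len(docs) - df + 0.5) / (df + 0.5))
            total += idf * tf * (k1 + 1) / (tf + norm)
        return total

    return sorted(range(len(docs)), key=lambda i: score(docs[i]), reverse=True)


def fuse(rankings, k=60):
    """Reciprocal rank fusion (assumed merge method): sum 1 / (k + rank)."""
    totals = Counter()
    for ranking in rankings:
        for rank, index in enumerate(ranking, start=1):
            totals[index] += 1 / (k + rank)
    return [index for index, _ in totals.most_common()]


# Hypothetical chunks.
chunks = [
    "error code E42 means disk full",
    "the disk stores cached embeddings",
    "restart the server after upgrades",
]
lexical = bm25_rank("E42 disk", chunks)  # [0, 1, 2]
semantic = [1, 2, 0]  # stand-in for an embedding index's ranking
print(fuse([lexical, semantic]))  # prints [1, 0, 2]
```

BM25 catches exact tokens such as an error code, while embeddings catch paraphrases. Fusing by rank avoids having to compare their differently scaled scores.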

Model Context Protocol

A protocol for building modular AI applications. Define custom tools and resources, implement MCP servers and clients, and handle the full integration lifecycle.
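
MCP clients and servers exchange JSON-RPC 2.0 messages. The following is a minimal sketch of the server side, assuming the tools/list and tools/call methods and their result shapes from the MCP specification; the shout tool and handle function are hypothetical, and initialization, transport, and resources are left out.

```python
import json

# Hypothetical tool registry: each entry pairs a public description with code.
TOOLS = {
    "shout": {
        "spec": {
            "name": "shout",
            "description": "Uppercase the given text.",
            "inputSchema": {
                "type": "object",
                "properties": {"text": {"type": "string"}},
                "required": ["text"],
            },
        },
        "run": lambda args: args["text"].upper(),
    },
}


def handle(raw):
    """Answer one JSON-RPC request string (method names assumed from the spec)."""
    message = json.loads(raw)
    reply = {"jsonrpc": "2.0", "id": message["id"]}
    if message["method"] == "tools/list":
        reply["result"] = {"tools": [t["spec"] for t in TOOLS.values()]}
    elif message["method"] == "tools/call":
        params = message["params"]
        text = TOOLS[params["name"]]["run"](params["arguments"])
        reply["result"] = {"content": [{"type": "text", "text": text}]}
    else:
        # -32601 is the JSON-RPC code for an unknown method.
        reply["error"] = {"code": -32601, "message": "Method not found"}
    return json.dumps(reply)


# A client first discovers the tools, then calls one by name.
listing = json.loads(handle('{"jsonrpc": "2.0", "id": 1, "method": "tools/list"}'))
call = json.loads(handle(json.dumps({
    "jsonrpc": "2.0",
    "id": 2,
    "method": "tools/call",
    "params": {"name": "shout", "arguments": {"text": "hello"}},
})))
print(call["result"]["content"][0]["text"])  # prints HELLO
```

Because clients discover tools at runtime, a server can add one without any change to client code.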

Anthropic apps: Claude Code and Computer Use

Two Anthropic tools in action. Claude Code accelerates development workflows, while Computer Use automates UI interactions. Includes MCP integration patterns.
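
UI automation of this kind generally runs as a loop: observe the screen, let the model choose an action, perform it, and repeat. This minimal sketch shows only that control flow; FakeScreen, fake_model, and the action fields are hypothetical and do not reflect the real Computer Use tool schema.

```python
class FakeScreen:
    """Hypothetical form with one text field and a submit button."""

    def __init__(self):
        self.field = ""
        self.submitted = False

    def observe(self):
        # A real loop would capture a screenshot; this returns the state.
        return {"field": self.field, "submitted": self.submitted}

    def perform(self, action):
        if action["kind"] == "type":
            self.field += action["text"]
        elif action["kind"] == "click" and action["target"] == "submit":
            self.submitted = True


def fake_model(observation):
    """Hypothetical stand-in: fill the field, submit, then report done."""
    if observation["submitted"]:
        return None
    if not observation["field"]:
        return {"kind": "type", "text": "hello"}
    return {"kind": "click", "target": "submit"}


def run(model, screen, max_steps=10):
    """Alternate observing and acting; return the number of actions taken."""
    for step in range(max_steps):
        action = model(screen.observe())
        if action is None:
            return step
        screen.perform(action)
    raise RuntimeError("step limit reached")


screen = FakeScreen()
steps = run(fake_model, screen)
print(steps)  # prints 2
```

The step limit keeps a confused model from acting indefinitely.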

Agents and workflows

Architecture patterns for autonomous AI systems. Understand parallel execution, operation chaining, conditional routing, and effective debugging strategies.
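
The three workflow patterns differ mainly in how model calls are arranged. Here is a minimal sketch of each, assuming a hypothetical call_model function that echoes its prompt in place of a real API call; the keyword classifier and templates are also hypothetical.

```python
from concurrent.futures import ThreadPoolExecutor


def call_model(prompt):
    """Hypothetical stand-in for an API call; echoes the prompt."""
    return f"[{prompt}]"


def parallel(prompts):
    """Run independent prompts concurrently; results keep input order."""
    with ThreadPoolExecutor() as pool:
        return list(pool.map(call_model, prompts))


def chain(text, instructions):
    """Feed each step's output into the next step."""
    for instruction in instructions:
        text = call_model(f"{instruction}: {text}")
    return text


def route(text, classify, templates):
    """Pick a specialized prompt by category, falling back to a default."""
    template = templates.get(classify(text), templates["default"])
    return call_model(template.format(text=text))


def classify(text):
    # Hypothetical keyword rule; a real router might ask the model instead.
    return "billing" if "invoice" in text.lower() else "other"


templates = {"billing": "Billing: {text}", "default": "General: {text}"}

print(parallel(["a", "b"]))  # prints ['[a]', '[b]']
print(chain("notes", ["draft", "edit"]))  # prints [edit: [draft: notes]]
print(route("Lost invoice", classify, templates))  # prints [Billing: Lost invoice]
```

In all three, your code fixes the sequence of calls, which makes each intermediate result easy to log and inspect when debugging.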