Claude 101

Learn to use Claude for everyday work, from your first conversation and effective prompting to projects, artifacts, skills, and connected tools.

13 lessons · 2.5 hr · 1 quiz · Completion badge

What you’ll learn

By the end of this course, you’ll be able to:

  • Explain what Claude is and have an effective first conversation with it
  • Write clear prompts, refine them when results miss, and apply the AI Fluency framework to get better outcomes
  • Distinguish the three shapes of work in the Claude desktop app (working turn by turn, handing work off, and building software) and recognize which one a task calls for
  • Use Projects and Skills to give Claude reusable context, and create and share designs, decks, and documents as artifacts
  • Connect your tools, company knowledge, and the web with Connectors, Enterprise Search, and Research
  • Apply Claude to tasks across common roles and explore Claude Code, Claude Tag, Claude Design, Claude for Microsoft 365, and Claude in Chrome

Claude 101 is the starting point for anyone bringing Claude into their everyday work. You'll begin with your first conversation and the basics of effective prompting, then move on to projects, artifacts, and skills. From there, you'll use Connectors, Enterprise Search, and Research to work with your tools, your company's knowledge, and the web. Along the way you'll see how Chat, Cowork, and Code in the desktop app fit different kinds of tasks, and you'll finish with role-based use cases and a tour of Claude Code, Claude Tag, Claude Design, Claude for Microsoft 365, and Claude in Chrome.

Prerequisites

  • A Claude account on any plan (Free, Pro, Max, Ultra, Team, or Enterprise)
  • No prior experience with Claude or other AI assistants needed
  • A few features covered here require a paid plan to try hands-on: Cowork and Research (Pro, Max, Ultra, Team, and Enterprise plans) and Enterprise Search (Team and Enterprise plans). On Team and Enterprise, your admin controls whether designs, decks, and documents are available. Each lesson notes where this applies.

Who this course is for

Anyone getting started with Claude at work: new users who want a guided path from first message to confident daily use, and existing users who want a structured tour of projects, artifacts, skills, Connectors, Enterprise Search, and Research.