Claude Code in Action

Run long, hands-off Claude Code sessions you can trust: steer, configure, automate, and verify

9 lessons · 1 hr · 1 quiz · Completion badge

What you’ll learn

By the end of this course, you’ll be able to:
  • Steer the work: scope tasks with plan mode, direct compaction so summaries keep what matters, use the rewind menu to course-correct, and choose between hands-on steering and autonomous goal and loop runs
  • Configure Claude: write a lean CLAUDE.md that Claude actually follows, package repeated procedures as skills, pick the right permission mode for each job, and enforce non-negotiable rules with hooks
  • Automate repeat work: schedule prompts as routines on Anthropic infrastructure, drop to headless mode when a job needs your own pipeline, and wire Claude into pull requests with managed code review and the GitHub action
  • Verify and share: check unsupervised runs more closely the less you watched them, gate turns on real test results with hooks, and package a setup you trust as a plugin your whole team can install
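
To give a feel for gating a turn on real test results, here is a minimal sketch of a hook script, not material from the course. It assumes a Stop hook that receives a JSON event on stdin, that exit code 2 keeps Claude working and feeds stderr back to it, and that the event carries a stop_hook_active flag; check these against the current hooks reference. The function name gate, the 2,000-character output limit, and passing the test command as arguments are hypothetical choices.

```python
import json
import subprocess
import sys


def gate(event: dict, test_cmd: list) -> tuple:
    """Hypothetical helper: return (exit_code, feedback) for a Stop hook."""
    # Assumption: this flag is true when Claude is already continuing because
    # of a Stop hook. Allowing the stop here avoids an endless retry loop.
    if event.get("stop_hook_active"):
        return 0, ""

    # Run the project's tests and trust their exit status, not Claude's summary.
    result = subprocess.run(test_cmd, capture_output=True, text=True)
    if result.returncode == 0:
        return 0, ""

    # Keep only the end of the output so the feedback stays short.
    tail = (result.stdout + result.stderr)[-2000:]
    # Assumption: exit code 2 blocks the stop and shows stderr to Claude.
    return 2, "Tests failed; fix them before finishing:\n" + tail


# The test command comes from the arguments, e.g. `python gate.py pytest -q`.
if __name__ == "__main__" and sys.argv[1:]:
    code, feedback = gate(json.load(sys.stdin), sys.argv[1:])
    if feedback:
        print(feedback, file=sys.stderr)
    sys.exit(code)
```

As written, the script forces one retry and then lets the turn end, so a stubborn failure still needs your review. A retry counter would make the gate stricter at the cost of longer runs.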

Who it’s for

Developers who already use Claude Code for single prompts and want to move to longer, less supervised, team-wide workflows.

Before you start
  • You already use Claude Code for single prompts
  • Basic familiarity with Git and the command line

Claude Code in Action teaches you to take Claude Code beyond quick tasks and trust the result. You will scope and steer long sessions, write instructions Claude actually follows, enforce the rules that cannot be skipped, delegate work to hands-off and scheduled runs, and verify what comes back from runs no one watched. By the end, you can point Claude at hours of work, walk away, and check what it did with confidence.
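
One way to enforce a rule that cannot be skipped is to check it in code rather than in an instruction. The following is a minimal sketch, not the course’s own solution, assuming a PreToolUse hook whose JSON event includes tool_name and tool_input.file_path, file-editing tools named Edit and Write, and exit code 2 as the signal to block the call. The function name check and the example patterns are hypothetical.

```python
import json
import sys
from fnmatch import fnmatch
from pathlib import PurePath


def check(event: dict, protected: list) -> tuple:
    """Hypothetical helper: return (exit_code, feedback) for a PreToolUse hook."""
    # Assumption: file edits arrive under these tool names.
    if event.get("tool_name") not in {"Edit", "Write"}:
        return 0, ""

    # Assumption: the target path is in tool_input.file_path.
    path = event.get("tool_input", {}).get("file_path", "")
    # Match glob patterns against the file name only, not the directory.
    name = PurePath(path).name
    if any(fnmatch(name, pattern) for pattern in protected):
        # Assumption: exit code 2 blocks the call and shows stderr to Claude.
        return 2, f"{path} is protected; do not modify it."
    return 0, ""


# Patterns come from the arguments, e.g. `python guard.py .env '*.pem'`.
if __name__ == "__main__" and sys.argv[1:]:
    code, feedback = check(json.load(sys.stdin), sys.argv[1:])
    if feedback:
        print(feedback, file=sys.stderr)
    sys.exit(code)
```

This sketch inspects only the file-editing tools, so a shell command that writes to the same file would need its own check.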