Claude Platform 101

This course teaches developers to build on the Claude Platform from the ground up, whether you've made a few API calls or have only used Claude through a chat window.

1.5 hr · 1 quiz

What you’ll learn

By the end of this course, you’ll be able to:
  • Send your first API request with messages.create and read the structured response
  • Choose the right model for a job (Fable, Opus, Sonnet, or Haiku) by running a simple evaluation and weighing cost and latency
  • Build the agent loop by hand, then collapse it with the SDK's Tool Runner once you understand what it does for you
  • Give Claude reach through tool use and let it reason through hard problems with extended thinking
  • Extend an agent with Anthropic's built-in tools (web search, code execution, web fetch), Skills, and MCP servers
  • Keep a long-running agent inside the context window and affordable with the four context-management patterns
  • Build a managed agent end to end, consuming the event stream as Anthropic runs the loop and reports back
  • Build with the API using Claude Code itself, and review the code an agent writes for you

There's a wide gap between chatting with Claude in a browser tab and building Claude into something you ship. A chat answers a question and the thread ends there. An application sends Claude structured requests, hands it tools, lets it act on real systems, and runs that loop for one user or a million. The Claude Platform exists to close that gap, and building on it is a different skill from prompting. Getting value out of the platform means understanding what's in a request, how an agent decides what to do, and where the costs and limits live.

We start from first principles: what an API request contains, what an agent loop is, how the context window bounds what Claude can see, and how tools and permissions decide what it can do. With that foundation, the techniques later in the course become things you understand rather than a list of calls to copy.
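As a preview of what a request contains, here is a minimal sketch using the Python SDK's messages.create. The helper names (build_request, extract_text), the prompts, and the CLAUDE_MODEL environment variable are assumptions for illustration, not course code; set CLAUDE_MODEL to whichever model ID you want to try.

```python
import os


def build_request(model: str, question: str) -> dict:
    """Hypothetical helper: collect the core fields of one request."""
    return {
        "model": model,                       # which model answers
        "max_tokens": 256,                    # upper bound on output length
        "system": "Answer in one sentence.",  # standing instructions (example)
        "messages": [{"role": "user", "content": question}],  # the conversation
    }


def extract_text(content) -> str:
    """Hypothetical helper: join only the text blocks of a response."""
    return "".join(block.text for block in content if block.type == "text")


# Call the API only when a key and a model ID are configured.
# CLAUDE_MODEL is an assumed variable name, not one the SDK reads.
if os.environ.get("ANTHROPIC_API_KEY") and os.environ.get("CLAUDE_MODEL"):
    import anthropic

    client = anthropic.Anthropic()  # picks up ANTHROPIC_API_KEY
    request = build_request(os.environ["CLAUDE_MODEL"], "What is a context window?")
    response = client.messages.create(**request)
    print(extract_text(response.content))
    # Why generation stopped, and the token counts that drive cost.
    print(response.stop_reason, response.usage.input_tokens, response.usage.output_tokens)
```

The response is a list of typed content blocks rather than a single string, which is why the sketch filters on each block's type.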

You'll send your first request and read the response, then choose the right model for a job (Fable, Opus, Sonnet, or Haiku) and weigh the cost-and-latency trade-off on your own examples instead of guessing. From there you'll build the agent loop by hand to see how Claude acts, observes, and decides, then collapse that hand-written loop with the SDK's Tool Runner once you understand what it does for you. You'll give Claude reach through tool use and let it reason through hard problems with extended thinking.
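A hand-written agent loop can be sketched roughly as follows. The get_order_status tool, its sample data, the run_agent function, and the five-turn cap are hypothetical choices for illustration, and the lessons may structure the loop differently.

```python
def get_order_status(order_id: str) -> str:
    """Hypothetical tool backed by made-up sample data."""
    return {"A-100": "shipped"}.get(order_id, "unknown order")


# The schema tells Claude what the tool does and which input it expects.
TOOLS = [{
    "name": "get_order_status",
    "description": "Look up the shipping status of an order by its ID.",
    "input_schema": {
        "type": "object",
        "properties": {"order_id": {"type": "string"}},
        "required": ["order_id"],
    },
}]
HANDLERS = {"get_order_status": get_order_status}


def run_agent(client, model: str, prompt: str, max_turns: int = 5) -> str:
    """Hypothetical loop: decide, act, observe, repeat."""
    messages = [{"role": "user", "content": prompt}]
    for _ in range(max_turns):  # assumed cap so the loop cannot run forever
        # Decide: Claude either answers or asks for a tool.
        response = client.messages.create(
            model=model, max_tokens=1024, tools=TOOLS, messages=messages
        )
        messages.append({"role": "assistant", "content": response.content})
        if response.stop_reason != "tool_use":
            return "".join(b.text for b in response.content if b.type == "text")

        # Act: run every requested tool in your own code.
        results = [
            {
                "type": "tool_result",
                "tool_use_id": block.id,  # ties the result to its request
                "content": HANDLERS[block.name](**block.input),
            }
            for block in response.content
            if block.type == "tool_use"
        ]
        # Observe: send the results back as the next user turn.
        messages.append({"role": "user", "content": results})
    raise RuntimeError("agent did not finish within max_turns")
```

To try it, pass an anthropic.Anthropic() client, a model ID, and a prompt such as "Where is order A-100?". The bookkeeping inside the loop is the kind of work a tool runner takes off your hands.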

The middle of the course extends an agent beyond your own code: built-in tools (web search, code execution, web fetch) that run on Anthropic's infrastructure, Skills that package a procedure once so you can reuse it across calls, MCP servers that connect Claude to third-party tools without your having to write a schema, and the context-management patterns that keep a long-running agent inside the window and affordable past turn ten.
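To give a feel for context management, this sketch shows one simple client-side tactic: blanking out old tool results before resending the history. The function name, the placeholder text, and the keep_last default are assumptions, and the tactic is an illustration rather than a summary of the course's patterns.

```python
PLACEHOLDER = "[older tool result cleared]"  # hypothetical marker text


def clear_old_tool_results(messages: list, keep_last: int = 2) -> list:
    """Hypothetical helper: copy the history, keeping only the newest tool results."""
    # Locate every tool_result block as a (message index, block index) pair.
    positions = [
        (i, j)
        for i, message in enumerate(messages)
        if isinstance(message["content"], list)
        for j, block in enumerate(message["content"])
        if isinstance(block, dict) and block.get("type") == "tool_result"
    ]
    stale = positions[: max(len(positions) - keep_last, 0)]

    trimmed = list(messages)
    for i, j in stale:
        # Copy before editing so the caller's history is left untouched.
        blocks = list(trimmed[i]["content"])
        blocks[j] = {**blocks[j], "content": PLACEHOLDER}
        trimmed[i] = {**trimmed[i], "content": blocks}
    return trimmed
```

Replacing the content instead of deleting the block keeps each tool_use_id paired with its result while bulky output stops being resent on every turn. If your model runs a preserved thinking check, this counts as an edit to history and invalidates every thinking block after it, so the next request can be rejected; on those models, use server-side context editing or drop the affected thinking blocks when you prune.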

The final section hands work off. You'll learn when to run your own loop and when to let Anthropic run a sandboxed, managed agent for you, then build one end to end, consuming the event stream as Anthropic runs the loop and reports back. A standalone lesson shows you how to build with the API using Claude Code itself. That lesson leans on the rest of the course: you need to know what good code looks like to review what an agent writes for you. Most lessons include a code demo you can adapt for your own projects.

Prerequisites

You should be comfortable reading and writing code in at least one language and have basic command-line familiarity. You don't need prior experience building with LLMs.

Most demos use the Python SDK (anthropic, installed with pip). The lessons "Your first API call", "What is tool use?" and "Building with Claude Code" use the TypeScript SDK (@anthropic-ai/sdk) with Node and npm. You don't need to be an expert in either language, but you should be able to follow along and run a script.

You'll also need a Claude Console account and an API key from platform.claude.com. Before your first API call, check the Billing page in the Claude Console and add credit there if you have none.
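If you'd like to confirm your Python setup first, a small check like this sketch may help. It assumes you keep your key in the ANTHROPIC_API_KEY environment variable; the function name is hypothetical.

```python
import importlib.util
import os


def missing_prerequisites(env=os.environ) -> list:
    """Hypothetical helper: list local setup steps that still look undone."""
    problems = []
    # find_spec returns None when the package cannot be found.
    if importlib.util.find_spec("anthropic") is None:
        problems.append("Install the SDK: pip install anthropic")
    # Assumption: the key lives in this environment variable.
    if not env.get("ANTHROPIC_API_KEY"):
        problems.append("Set ANTHROPIC_API_KEY to your API key")
    return problems


for problem in missing_prerequisites():
    print(problem)
```

This only inspects your machine. It can't tell whether the key is valid or whether your account has credit.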

Who this is for

Developers who've used Claude in a chat window and want to build it into their own applications, whether that means adding AI features to an existing product or prototyping an agent from scratch. If you've sent a handful of API calls but stalled at "how do I make this act on its own" or "how do I connect it to my real systems," this course is the bridge from a single request to a production agent. You don't need prior agent experience; each lesson builds on the one before it.