Claude with Amazon Bedrock

Integrating and deploying Claude through Amazon Bedrock: API implementation, tool use, RAG pipelines, agents, and production-ready applications on AWS.

8 hr

What you’ll learn

By the end of this course, you’ll be able to:
  • Use Anthropic models on Amazon Bedrock to run multi-turn conversations and configure system prompts
  • Build and evaluate prompts using structured approaches
  • Design and integrate custom tools using JSON Schema for function calling and batch processing
  • Develop RAG pipelines with text chunking, embeddings, BM25 search, and contextual retrieval techniques
  • Configure and optimize Claude's advanced features, including extended thinking, vision, and prompt caching
  • Use Claude Code for automated debugging and task execution
  • Implement Model Context Protocol (MCP) for defining tools, resources, and prompts in client applications
  • Optimize inference through streaming, temperature control, and structured data extraction
  • Build prompt evaluation frameworks with model-based and code-based grading

Who it’s for

Developers who want to add AI features to their apps

Before you start
  • Proficiency in Python programming
  • Basic knowledge of handling JSON data
  • AWS account with Bedrock access

This course covers using Claude models through the Amazon Bedrock API, from basic requests to advanced agent implementations. You'll learn to make API calls, implement tool use, build RAG pipelines, work with MCP servers, and automate tasks with features like Claude Code and computer use.

Inside the course

Course introduction

1 lesson

Start here for the fundamentals.

Working with the API

9 lessons

Covers API authentication, basic requests, conversation management, system prompts, and structured output generation.
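
For a feel of what conversation management involves, here is a minimal sketch, using boto3 and Bedrock's Converse API. The Chat class and the connect helper are hypothetical; the model ID and region depend on your own account.

```python
def connect(region):
    """Hypothetical helper: boto3 picks up credentials from your AWS config."""
    import boto3  # imported here so Chat also works with a stub client

    return boto3.client("bedrock-runtime", region_name=region)


class Chat:
    """Hypothetical wrapper that keeps the conversation history client-side."""

    def __init__(self, client, model_id, system_prompt):
        self.client = client
        self.model_id = model_id
        self.system = [{"text": system_prompt}]
        self.messages = []

    def send(self, text):
        self.messages.append({"role": "user", "content": [{"text": text}]})
        # Each request is stateless, so the full history is sent every time.
        response = self.client.converse(
            modelId=self.model_id,
            system=self.system,
            messages=self.messages,
            # Value chosen only for illustration.
            inferenceConfig={"maxTokens": 512},
        )
        reply = response["output"]["message"]
        self.messages.append(reply)  # keep the reply as context for next turn
        return "".join(block.get("text", "") for block in reply["content"])
```

To try it, build Chat(connect(your_region), your_model_id, "Answer briefly.") and call send twice; the second call carries the first exchange with it.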

Prompt engineering

6 lessons

Learn to write prompts that actually work. Focuses on prompting strategies, evaluation frameworks, and systematic testing approaches.
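
Systematic testing can be as small as running one prompt over a fixed set of cases and averaging a score. This is a rough sketch of code-based grading, assuming the prompt should return a JSON object; grade_json, evaluate, the test case fields, and the generate callback (any function that sends a prompt to the model and returns its text) are all hypothetical.

```python
import json
from statistics import mean


def grade_json(output, required_keys):
    """Hypothetical grader: fraction of required keys present in the output."""
    try:
        data = json.loads(output)
    except json.JSONDecodeError:
        return 0.0  # unparseable output earns nothing
    if not isinstance(data, dict):
        return 0.0  # valid JSON, but not the object we asked for
    return sum(key in data for key in required_keys) / len(required_keys)


def evaluate(generate, template, cases):
    """Run the template on every case and return the mean score (0 to 1).

    Assumed case shape: {"text": str, "keys": non-empty list of str}.
    """
    scores = []
    for case in cases:
        # str.replace leaves any literal JSON braces in the template intact.
        prompt = template.replace("{text}", case["text"])
        scores.append(grade_json(generate(prompt), case["keys"]))
    return mean(scores)
```

Scoring two templates against the same cases gives a number to compare. A model-based grader would slot in where grade_json is called, asking a model to judge the output instead.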

Tool use

13 lessons

Extend Claude with custom tools and functions. Build apps that use function calling, multi-turn tool interactions, batch tool calling, and built-in utilities.
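
A multi-turn tool interaction is a loop: the model asks for a tool, your code runs it, and the result goes back as the next message. A minimal sketch, assuming a boto3 bedrock-runtime client and the Converse API; the word_count tool, the run function, and the turn limit are hypothetical.

```python
def word_count(text):
    """Hypothetical tool the model can call."""
    return {"count": len(text.split())}


TOOLS = {"word_count": word_count}

# The JSON Schema tells the model which arguments the tool expects.
TOOL_CONFIG = {"tools": [{"toolSpec": {
    "name": "word_count",
    "description": "Count the words in a piece of text.",
    "inputSchema": {"json": {
        "type": "object",
        "properties": {"text": {"type": "string"}},
        "required": ["text"],
    }},
}}]}


def run(client, model_id, prompt, max_turns=5):  # turn limit is an assumption
    messages = [{"role": "user", "content": [{"text": prompt}]}]
    for _ in range(max_turns):
        response = client.converse(
            modelId=model_id, messages=messages, toolConfig=TOOL_CONFIG
        )
        message = response["output"]["message"]
        messages.append(message)
        if response["stopReason"] != "tool_use":
            return "".join(b.get("text", "") for b in message["content"])

        # One reply may request several tools; answer them all in one message.
        results = []
        for block in message["content"]:
            if "toolUse" in block:
                call = block["toolUse"]
                output = TOOLS[call["name"]](**call["input"])
                results.append({"toolResult": {
                    "toolUseId": call["toolUseId"],  # ties result to request
                    "content": [{"json": output}],
                }})
        messages.append({"role": "user", "content": results})
    raise RuntimeError("no final answer within max_turns")
```

The turn limit keeps a model that never stops requesting tools from looping forever.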

Retrieval Augmented Generation

10 lessons

Implementation guide for production RAG systems. Covers text chunking, embeddings, hybrid search with BM25, multi-index architectures, reranking, and contextual retrieval.
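
Here is one way chunking and hybrid search might fit together. It is a sketch under a few assumptions: word-based chunks with overlap, common default values for the BM25 parameters k1 and b, and reciprocal rank fusion to merge rankings (one popular choice, and the one the lessons use). All function names are hypothetical.

```python
import math
import re
from collections import Counter, defaultdict


def chunk(text, size=200, overlap=40):  # assumed sizes, in words
    """Split text into overlapping word windows."""
    words = text.split()
    starts = range(0, max(len(words) - overlap, 1), size - overlap)
    return [" ".join(words[i:i + size]) for i in starts]


def tokenize(text):
    return re.findall(r"[a-z0-9]+", text.lower())


def bm25_rank(query, chunks, k1=1.5, b=0.75):  # assumed parameter values
    """Return chunk indices sorted from best to worst BM25 score."""
    docs = [Counter(tokenize(c)) for c in chunks]
    lengths = [sum(d.values()) for d in docs]
    avg_len = sum(lengths) / len(docs)
    scores = [0.0] * len(docs)
    for term in set(tokenize(query)):
        df = sum(term in d for d in docs)
        # Terms found in fewer chunks get a higher weight.
        idf = math.log(1 + (len(docs) - df + 0.5) / (df + 0.5))
        for i, doc in enumerate(docs):
            tf = doc[term]
            # Repeats saturate, and long chunks are penalized.
            norm = k1 * (1 - b + b * lengths[i] / avg_len)
            scores[i] += idf * tf * (k1 + 1) / (tf + norm)
    return sorted(range(len(docs)), key=lambda i: -scores[i])


def fuse(rankings, k=60):  # k=60 is a conventional choice
    """Reciprocal rank fusion: sum 1 / (k + rank) across all rankings."""
    scores = defaultdict(float)
    for ranking in rankings:
        for rank, index in enumerate(ranking, start=1):
            scores[index] += 1 / (k + rank)
    return sorted(scores, key=lambda i: -scores[i])
```

Passing fuse both the BM25 ranking and a ranking from an embedding index gives the hybrid result. Because it uses ranks rather than raw scores, the two indexes don't need to share a scale.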

Model Context Protocol

12 lessons

The protocol for building modular AI applications. Define custom tools and resources, implement MCP servers and clients, and handle the full integration lifecycle.
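
As a taste of the server side, this is a minimal sketch assuming the FastMCP class from version 1.x of the MCP Python SDK (the mcp package). The document store, function names, server name, and URI scheme are hypothetical.

```python
DOCS = {"plan.md": "Ship the beta in March."}  # hypothetical in-memory store


def edit_doc(doc_id: str, old: str, new: str) -> str:
    """Replace text in a document and return the updated contents."""
    DOCS[doc_id] = DOCS[doc_id].replace(old, new)
    return DOCS[doc_id]


def read_doc(doc_id: str) -> str:
    """Return the contents of a document."""
    return DOCS[doc_id]


def build_server():
    # Assumed import path (SDK 1.x); kept local so the logic above
    # can be tested without the SDK installed.
    from mcp.server.fastmcp import FastMCP

    server = FastMCP("docs")
    # Tool: an action the model can call. Its input schema comes from
    # the type hints and its description from the docstring.
    server.tool()(edit_doc)
    # Resource: data the client reads by URI; {doc_id} maps to the argument.
    server.resource("docs://{doc_id}")(read_doc)
    return server
```

Calling build_server().run(transport="stdio") would serve both over standard input and output, ready for an MCP client to connect.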

Agents

7 lessons

Two powerful Anthropic tools in action: Claude Code accelerates development workflows, and Computer Use automates UI interactions. Includes MCP integration patterns.
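
One simple integration pattern is pointing Claude Code at a local MCP server. This sketch assumes Claude Code reads project-level servers from the mcpServers key of a .mcp.json file in the project root; the register_server helper is hypothetical.

```python
import json
from pathlib import Path


def register_server(project_dir, name, command, args):
    """Hypothetical helper: add a local MCP server entry to .mcp.json."""
    path = Path(project_dir) / ".mcp.json"  # assumed config location
    # Load the existing file so servers already listed are preserved.
    config = json.loads(path.read_text()) if path.exists() else {}
    config.setdefault("mcpServers", {})[name] = {
        "command": command,  # executable used to launch the server
        "args": list(args),
    }
    path.write_text(json.dumps(config, indent=2))
    return config
```

For example, register_server(".", "docs", "python", ["server.py"]) would list a hypothetical server.py under the name docs.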