This course covers using Claude models on Google Cloud. You'll implement core API features like streaming and tool use, build systematic prompt evaluation pipelines, learn how retrieval augmented generation (RAG) systems work, and explore agent architectures.
Claude on Google Cloud
Working with Anthropic models through Google Cloud's Agent Platform: setup, prompting, tool use, RAG, agents, and production deployment patterns.
What you'll learn
- Set up and configure Claude models through Google Cloud's Agent Platform
- Implement multi-turn conversations that manage message history and context
- Design and evaluate prompts using systematic testing workflows and automated grading techniques
- Apply prompt engineering principles including XML tag structuring, example-based learning, and output control
- Build tool-use integrations that let Claude interact with external functions and APIs
- Develop RAG pipelines using text chunking, embeddings, BM25 search, and contextual retrieval techniques
- Use advanced Claude features, including vision, PDF processing, citation generation, and prompt caching
- Use the Model Context Protocol (MCP) to create custom tools, resources, and prompt templates
- Design agent-based workflows with parallelization, chaining, and routing patterns for complex AI systems
Who this course is for
Developers who want to add AI features to their apps
Prerequisites
- Proficiency in Python programming
- Basic experience working with JSON data
- A Google Cloud account with Agent Platform access
- A Claude API key alongside your Google Cloud account, because the project in the Model Context Protocol section calls the Claude API directly
Inside the course
Accessing Claude with the API
Start here for the fundamentals. Covers API authentication, basic requests, conversation management, system prompts, and structured output generation.
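As a taste of conversation management, here is a minimal sketch, assuming a stateless Messages-style API where the client resends the full history on every request. The `Conversation` class, the `fake_send` stub, and the `MODEL_ID` placeholder are hypothetical, not course code.

```python
from typing import Callable


class Conversation:
    """Hypothetical helper that keeps the message history on the client."""

    def __init__(self, send: Callable[[dict], str], model: str, system: str,
                 max_tokens: int = 1024) -> None:
        self.send = send  # assumption: takes a request dict, returns reply text
        self.model = model
        self.system = system
        self.max_tokens = max_tokens
        self.messages: list[dict] = []

    def ask(self, text: str) -> str:
        self.messages.append({"role": "user", "content": text})
        request = {
            "model": self.model,
            "max_tokens": self.max_tokens,
            "system": self.system,  # sent as its own field, not as a message
            "messages": list(self.messages),  # the whole history, every time
        }
        reply = self.send(request)
        # Record the reply so the next turn has it as context.
        self.messages.append({"role": "assistant", "content": reply})
        return reply


def fake_send(request: dict) -> str:
    """Offline stand-in for the API call; reports how much history it got."""
    return f"received {len(request['messages'])} message(s)"


chat = Conversation(fake_send, model="MODEL_ID", system="Answer briefly.")
print(chat.ask("What is BM25?"))       # received 1 message(s)
print(chat.ask("When does it help?"))  # received 3 message(s)
```

Passing `send` in as an argument keeps the history logic testable offline; in a real app it would wrap an authenticated API call.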
Prompt evaluation
Prompt engineering techniques
Learn to write prompts that actually work. Focuses on prompting strategies, evaluation frameworks, and systematic testing approaches.
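Systematic testing boils down to running each prompt version over the same test cases and comparing scores. This is a rough sketch with a code-based grader; the function names, test cases, prompts, and `fake_model` stub are all hypothetical.

```python
import json
from statistics import mean
from typing import Callable


def grade_json(output: str, keys: list[str]) -> float:
    """Score 0 to 1: the share of required keys found in a JSON object."""
    try:
        data = json.loads(output)
    except json.JSONDecodeError:
        return 0.0
    if not isinstance(data, dict):
        return 0.0
    return sum(key in data for key in keys) / len(keys)


def run_eval(template: str, cases: list[dict],
             model: Callable[[str], str]) -> float:
    """Fill the template for every case and average the grades."""
    return mean(
        grade_json(model(template.format(text=case["text"])), case["keys"])
        for case in cases
    )


def fake_model(prompt: str) -> str:
    """Hypothetical offline stub: emits JSON only when told to."""
    if "only JSON" in prompt:
        return '{"name": "Ada", "city": "London"}'
    return "Sure! Here is a description."


# Hypothetical test set and two prompt versions to compare.
CASES = [{"text": "Ada lives in London.", "keys": ["name", "city"]}]
VAGUE = "Describe this person: {text}"
STRICT = "Return only JSON with keys name and city.\n<text>{text}</text>"

print(run_eval(VAGUE, CASES, fake_model))   # 0.0
print(run_eval(STRICT, CASES, fake_model))  # 1.0
```

A code grader suits checks like format validity; subjective qualities such as tone usually need a model or a person as the grader.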
Tool use with Claude
Extend Claude with custom tools and functions. Build apps with function calling, multi-turn tool interactions, batch tool calling, and built-in utilities.
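A multi-turn tool interaction is a loop: the model requests tools, your code runs them, and the results go back as the next user message. The sketch below assumes responses are plain dicts shaped like Messages API `tool_use` and `tool_result` blocks; the `add` tool, `run_tool_loop`, and `fake_model` are hypothetical.

```python
import json

# Hypothetical tool: a Python function plus the schema shown to the model.
TOOLS = {"add": lambda a, b: a + b}
SCHEMAS = [{
    "name": "add",
    "description": "Add two numbers.",
    "input_schema": {
        "type": "object",
        "properties": {"a": {"type": "number"}, "b": {"type": "number"}},
        "required": ["a", "b"],
    },
}]


def run_tool_loop(call_model, prompt: str, max_turns: int = 5) -> str:
    messages = [{"role": "user", "content": prompt}]
    for _ in range(max_turns):
        response = call_model(messages, SCHEMAS)
        blocks = response["content"]
        messages.append({"role": "assistant", "content": blocks})
        if response["stop_reason"] != "tool_use":
            return "".join(b["text"] for b in blocks if b["type"] == "text")
        results = []
        # One response may request several tools; answer them all together.
        for block in (b for b in blocks if b["type"] == "tool_use"):
            try:
                output = json.dumps(TOOLS[block["name"]](**block["input"]))
                failed = False
            except Exception as exc:  # report failures so the model can react
                output, failed = repr(exc), True
            results.append({"type": "tool_result", "tool_use_id": block["id"],
                            "content": output, "is_error": failed})
        messages.append({"role": "user", "content": results})
    raise RuntimeError("no final answer within max_turns")


def fake_model(messages, tools):
    """Offline stub: requests `add` first, then reports the tool result."""
    if len(messages) == 1:
        call = {"type": "tool_use", "id": "call_1", "name": "add",
                "input": {"a": 2, "b": 3}}
        return {"stop_reason": "tool_use", "content": [call]}
    value = messages[-1]["content"][0]["content"]
    text = {"type": "text", "text": f"The sum is {value}"}
    return {"stop_reason": "end_turn", "content": [text]}


print(run_tool_loop(fake_model, "What is 2 + 3?"))  # The sum is 5
```

The `max_turns` cap keeps a model that never stops requesting tools from looping forever.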
Retrieval Augmented Generation
Implementation guide for production RAG systems. Covers text chunking, embeddings, hybrid search with BM25, multi-index architectures, reranking, and contextual retrieval.
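To make hybrid search concrete, this sketch chunks text, ranks chunks with BM25, and merges that ranking with an embedding ranking. Reciprocal rank fusion is one common merging method and is an assumption here, as are the function names, the constants `k1`, `b`, and `k`, and the hand-written embedding ranking.

```python
import math
import re
from collections import Counter, defaultdict


def chunk_text(text: str, size: int, overlap: int) -> list[str]:
    """Split into word windows of `size`, sharing `overlap` words (< size)."""
    words = text.split()
    starts = range(0, max(len(words) - overlap, 1), size - overlap)
    return [" ".join(words[i:i + size]) for i in starts]


def tokenize(text: str) -> list[str]:
    return re.findall(r"\w+", text.lower())


def bm25_rank(query: str, docs: list[str], k1: float = 1.5,
              b: float = 0.75) -> list[int]:
    """Return indices of docs matching the query, best first."""
    counts = [Counter(tokenize(doc)) for doc in docs]
    lengths = [sum(c.values()) for c in counts]
    avg_len = sum(lengths) / len(docs)
    scores: dict[int, float] = defaultdict(float)
    for term in set(tokenize(query)):
        df = sum(term in c for c in counts)
        idf = math.log(1 + (len(docs) - df + 0.5) / (df + 0.5))
        for i, c in enumerate(counts):
            if tf := c[term]:
                # Saturate term frequency and penalize long documents.
                norm = k1 * (1 - b + b * lengths[i] / avg_len)
                scores[i] += idf * tf * (k1 + 1) / (tf + norm)
    return sorted(scores, key=scores.get, reverse=True)


def fuse(rankings: list[list[int]], k: int = 60) -> list[int]:
    """Reciprocal rank fusion: each list adds 1 / (k + rank) per document."""
    scores: dict[int, float] = defaultdict(float)
    for ranking in rankings:
        for rank, doc in enumerate(ranking, start=1):
            scores[doc] += 1 / (k + rank)
    return sorted(scores, key=scores.get, reverse=True)


print(chunk_text("a b c d e f g", size=4, overlap=1))  # ['a b c d', 'd e f g']

chunks = [
    "Error E42 means the disk is full",
    "Free up storage space when the drive has no room",
    "Reset your password from the login page",
]
lexical = bm25_rank("error E42", chunks)
semantic = [1, 0, 2]  # hypothetical ranking from an embedding index
print(lexical, fuse([lexical, semantic]))  # [0] [0, 1, 2]
```

Fusing ranks instead of raw scores avoids putting BM25 scores and embedding similarities on a common scale.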
Features of Claude
Model Context Protocol
A protocol for building modular AI applications. Define custom tools and resources, implement MCP servers and clients, and handle the full integration lifecycle.
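MCP clients and servers exchange JSON-RPC 2.0 messages. This simplified sketch shows only the server side of `tools/list` and `tools/call`, leaving out the initialization handshake, the transport, and argument validation; the `word_count` tool and `handle` function are hypothetical.

```python
import json

# Hypothetical tool definition advertised to clients.
WORD_COUNT = {
    "name": "word_count",
    "description": "Count the words in a string.",
    "inputSchema": {
        "type": "object",
        "properties": {"text": {"type": "string"}},
        "required": ["text"],
    },
}


def handle(raw: str) -> str:
    """Answer one JSON-RPC request; the reply echoes the request id."""
    request = json.loads(raw)
    reply = {"jsonrpc": "2.0", "id": request["id"]}
    method = request["method"]
    params = request.get("params", {})
    if method == "tools/list":
        reply["result"] = {"tools": [WORD_COUNT]}
    elif method == "tools/call" and params.get("name") == "word_count":
        count = len(params["arguments"]["text"].split())
        reply["result"] = {"content": [{"type": "text", "text": str(count)}],
                           "isError": False}
    elif method == "tools/call":
        reply["error"] = {"code": -32602, "message": "Unknown tool"}
    else:
        reply["error"] = {"code": -32601, "message": "Method not found"}
    return json.dumps(reply)


# Client side: build a request, send it, and read the text result.
call = {"jsonrpc": "2.0", "id": 1, "method": "tools/call",
        "params": {"name": "word_count", "arguments": {"text": "one two three"}}}
answer = json.loads(handle(json.dumps(call)))
print(answer["result"]["content"][0]["text"])  # 3
```

A real project would normally let an MCP SDK generate these messages; the sketch only exposes their shape.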
Agents and workflows
Architecture patterns for autonomous AI systems. Understand parallel execution, operation chaining, conditional routing, and effective debugging strategies.
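Chaining, parallel execution, and routing can each be sketched in a few lines, assuming a model call is a function from prompt to text. The function names, prompt templates, and `fake_llm` stub are hypothetical.

```python
from concurrent.futures import ThreadPoolExecutor
from typing import Callable

LLM = Callable[[str], str]  # assumption: prompt in, text out


def chain(llm: LLM, steps: list[str], text: str) -> str:
    """Feed each step's output into the next step's prompt."""
    for template in steps:
        text = llm(template.format(input=text))
    return text


def parallel(llm: LLM, templates: list[str], text: str) -> list[str]:
    """Run independent prompts concurrently; results keep template order."""
    prompts = [template.format(input=text) for template in templates]
    with ThreadPoolExecutor() as pool:
        return list(pool.map(llm, prompts))


def route(llm: LLM, routes: dict[str, str], default: str, text: str) -> str:
    """Classify the input, then use the prompt registered for that label."""
    label = llm(f"Classify as one of {', '.join(routes)}: {text}")
    template = routes.get(label.strip().lower(), default)  # unknown -> default
    return llm(template.format(input=text))


def fake_llm(prompt: str) -> str:
    """Offline stub: classifies by keyword, otherwise echoes the prompt."""
    if prompt.startswith("Classify"):
        return "billing" if "refund" in prompt else "other"
    return f"[{prompt}]"


print(chain(fake_llm, ["Outline: {input}", "Draft: {input}"], "RAG"))
# [Draft: [Outline: RAG]]
print(parallel(fake_llm, ["Pros: {input}", "Cons: {input}"], "RAG"))
# ['[Pros: RAG]', '[Cons: RAG]']
print(route(fake_llm, {"billing": "Billing: {input}"}, "General: {input}",
            "I want a refund"))
# [Billing: I want a refund]
```

Because every pattern goes through the same `llm` callable, wrapping it in a logger records each prompt and response, which is a simple starting point for debugging.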