Deploying Claude Enterprise with Confidence: The five decisions that shape your rollout

Make the five decisions that shape how Claude works for your organization (Structure & Identity, Access, Governance, Spend, Visibility) and record them in the rollout plan you keep.

14 lessons · 2.5 hr · 1 quiz · Completion badge

What you’ll learn

By the end of this course, you’ll be able to:
  • Make and defend the five configuration decisions that determine whether Claude becomes infrastructure at your company
  • Choose among the options for each decision, and weigh what it costs to change your mind later
  • Trace how the decisions connect, and predict how a change to one setting cascades across the others
  • Turn your work-along companion into the rollout plan you walk your stakeholders through at kickoff

Who it’s for

You’re setting Claude up for your company and you’re the one who’ll keep it running, whether you’re about to provision, mid-pilot, or rebuilding. You’re in the admin console every week: opening connectors, reading the analytics dashboard, deciding which team gets access next, revisiting spend caps.

Before you start
  • No prior exposure assumed.
  • Owner access to your Claude Enterprise organization helps you work along, because the five decisions are organization-wide settings that take Owner-level access. It isn’t required to finish the course.

If you’re here, you’re leading or assisting with the rollout of Claude Enterprise at your company. This course walks you through the five decisions that shape how Claude works for your organization, in the order those decisions depend on each other.

Every decision lesson follows the same three steps: your decision · the choices you can make · if you change this later. A work-along companion, introduced in Lesson 1 and filled in lesson by lesson, records what you decide and who owns each decision, and becomes the rollout plan you keep. Pluto, a fictional company, is the running example throughout, so you see every decision made for a concrete organization before you make it for your own.