The documents and search results you send go into Claude's context window, where a long PDF can take up many tokens. Each turn of a conversation adds more tokens on top of those.
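
Here is a minimal sketch of how those tokens add up. It uses about 2.5 characters per token, the rough rate on the current tokenizer, and the 1,000,000-token window of the latest models. The text sizes and the helper names are assumptions for illustration. Real counts and limits depend on the model and the content.

```python
import math

# About 2.5 characters per token, a rough rate on the current tokenizer.
CHARS_PER_TOKEN = 2.5
# The window size of the latest models. The real limit depends on the model.
CONTEXT_WINDOW = 1_000_000


def estimate_tokens(text: str) -> int:
    """Hypothetical helper: a rough token estimate from character count."""
    return math.ceil(len(text) / CHARS_PER_TOKEN)


def tokens_after_each_turn(document: str, turns: list[str]) -> list[int]:
    """Hypothetical helper: the running total of the document plus all turns so far."""
    total = estimate_tokens(document)
    sizes = []
    for turn in turns:
        total += estimate_tokens(turn)
        sizes.append(total)
    return sizes


document = "x" * 1_250_000   # stand-in for a long document, about 500,000 tokens
turns = ["y" * 375_000] * 4  # four stand-in turns, about 150,000 tokens each

sizes = tokens_after_each_turn(document, turns)
print(sizes)  # [650000, 800000, 950000, 1100000]
print([size <= CONTEXT_WINDOW for size in sizes])  # [True, True, True, False]
```

With these numbers, the document alone fills half the window, and the fourth turn no longer fits.
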
This course teaches you to give Claude the right files and search results, know their cost in tokens, and fit them inside the context window.
When you finish, you can keep an agent going through many turns without running out of room in the context window. You can save time and money by caching the system prompt or documents that every request repeats. And with citations on, your users can check Claude's answers against your documents.
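
As a rough preview, this sketch builds a request body that marks the repeated content for caching and turns citations on for a document. The function name, model placeholder, prompt, and sample text are assumptions for illustration. Check the field names against the current Messages API reference before you rely on them.

```python
def build_request(system_prompt: str, title: str, text: str, question: str) -> dict:
    """Hypothetical helper: build a request with caching and citations."""
    return {
        "model": "YOUR_MODEL_ID",  # placeholder: use a real model ID
        "max_tokens": 1024,        # assumption: an example output limit
        "system": system_prompt,
        "messages": [
            {
                "role": "user",
                "content": [
                    {
                        "type": "document",
                        "source": {
                            "type": "text",
                            "media_type": "text/plain",
                            "data": text,
                        },
                        "title": title,
                        # Ask Claude to cite passages from this document.
                        "citations": {"enabled": True},
                        # Cache the prefix that ends here: system prompt and document.
                        "cache_control": {"type": "ephemeral"},
                    },
                    # The question changes per request, so it follows the cached part.
                    {"type": "text", "text": question},
                ],
            }
        ],
    }


request = build_request(
    "Answer using only the attached document.",
    "Sample policy",
    "Refunds are available for 30 days.",
    "How long do refunds last?",
)
```

Caching matches on a request's prefix, so the content that stays the same goes first and the question goes last. A prefix as short as this sample would fall below the minimum length for caching.
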
Prerequisites
You should already have made your first API request to Claude. The agent lessons also assume you know tool calls and the agent loop, which Claude Platform 101 teaches. The code is in Python, and you only need to be able to read it.
Who this course is for
This course fits you if your requests are growing toward the limit of Claude's context window. For example, your app sends more and more files, or your agent's conversations keep getting longer.
The lessons use the Messages API, one of two ways to build with Claude. With it, you write each request and any agent loop yourself. The other way is Claude Managed Agents, now in beta. It runs the loop and tools for you, reads files you upload, and has prompt caching and compaction built in.
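
To show what writing the loop yourself can look like, here is a minimal sketch. The names run_agent, fake_send, and search are hypothetical, and fake_send is a scripted stand-in for a real Messages API call so the example runs offline.

```python
def run_agent(send, tools, question, max_turns=10):
    """Hypothetical loop: call the model and run tools until it stops asking."""
    messages = [{"role": "user", "content": question}]
    for _ in range(max_turns):
        response = send(messages)
        messages.append({"role": "assistant", "content": response["content"]})
        if response["stop_reason"] != "tool_use":
            return messages
        # Run each requested tool and send the results back as a user turn.
        results = [
            {
                "type": "tool_result",
                "tool_use_id": block["id"],
                "content": tools[block["name"]](**block["input"]),
            }
            for block in response["content"]
            if block["type"] == "tool_use"
        ]
        messages.append({"role": "user", "content": results})
    raise RuntimeError("The agent did not finish within max_turns")


def fake_send(messages):
    """Assumption: a scripted model that calls one tool, then answers."""
    if len(messages) == 1:
        call = {"type": "tool_use", "id": "call_1", "name": "search",
                "input": {"query": "refunds"}}
        return {"stop_reason": "tool_use", "content": [call]}
    return {"stop_reason": "end_turn",
            "content": [{"type": "text", "text": "Done."}]}


def search(query):
    """Hypothetical tool that returns a placeholder result."""
    return f"Results for {query}"


history = run_agent(fake_send, {"search": search}, "Find the refund policy.")
print([m["role"] for m in history])  # ['user', 'assistant', 'user', 'assistant']
```

The loop resends the whole message list on every call, so each tool result it appends takes up room in the context window for the rest of the run.
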