Introduction to agent skills

Teach Claude Code your standards once with skills, so it applies them consistently.

6 lessons · 1 hr · No completion badge

What you’ll learn

By the end of this course, you’ll be able to:
  • Explain what skills are, where they live, and how Claude Code matches them to requests
  • Create a skill from scratch with valid SKILL.md frontmatter and verify it loads
  • Write effective skill descriptions and pre-approve tools with allowed-tools
  • Organize larger skills using progressive disclosure, reference files, and executable scripts
  • Choose between skills, CLAUDE.md, subagents, hooks, and MCP servers for a given use case
  • Share skills through project repositories, plugins, enterprise managed settings, and custom subagents
  • Diagnose triggering, loading, priority-conflict, and runtime issues with the skills validator and claude --debug

Skills let you teach Claude once and stop repeating yourself. Instead of pasting the same guidance into every prompt, you write it down in a place Claude Code reads automatically when a request matches, so the guidance is applied consistently every time.
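
To make that concrete, here is a minimal sketch of what a SKILL.md might look like, assuming a project-level skill stored under .claude/skills/. The skill name review-checklist, its description, the checklist items, and the tools listed are hypothetical, and the comma-separated allowed-tools format is an assumption to check against the current Claude Code documentation.

```markdown
---
# Hypothetical file: .claude/skills/review-checklist/SKILL.md
# Hypothetical skill name, chosen to match the directory name.
name: review-checklist
# Says what the skill does and when to use it, so requests can be matched to it.
description: Reviews code against the team checklist. Use when the user asks for a code review or feedback on a change.
# Assumption: comma-separated list; these tools only read and search files.
allowed-tools: Read, Grep, Glob
---

# Review checklist

<!-- Hypothetical team standards; replace them with your own. -->

1. Check that new functions have tests.
2. Flag errors that are caught and silently ignored.
3. Flag hard-coded credentials or environment-specific URLs.
4. Report each finding with its file path and a suggested fix.
```

With a skill like this in place, a request such as "review my changes" should match the description, and Claude can follow the checklist without you restating it in the prompt.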

This course takes you from your first SKILL.md to a full skills-based workflow that keeps Claude consistent, context-efficient, and aligned with your team's standards.