Introduction to Claude Cowork

Delegate multi-step work to Claude in Cowork: set up workspaces, give context, run task loops, and use plugins for research, documents, and browser tasks.

2.5 hr · 1 quiz

What you’ll learn

By the end of this course, you’ll be able to:
  • Explain what Claude Cowork is and the kind of work it is for
  • Set up a working folder, connectors, and a permission mode, and apply safe-working habits while Cowork acts on your behalf
  • Delegate a multi-step task end to end: write the prompt, answer clarifying questions, steer mid-task, and review the deliverable
  • Run recurring work with scheduled tasks, and start or check on a task from your phone or any browser
  • Give Cowork standing context through global instructions and projects
  • Build skills for your recurring processes, bundle them into plugins, and install or customize plugins
  • Extend Cowork to browser-based tools with Claude in Chrome and to Office documents with Claude for Microsoft 365
  • Validate a skill with evals and share team plugins through your organization's marketplace

Who it’s for

Knowledge workers who spend their day moving information between files, apps, and tools, and who want Claude to take on real, multi-step work.

Before you start
  • A paid Claude plan (Pro, Max, Team, or Enterprise)
  • The Claude desktop app, for the lessons that work on folders on your computer
  • Comfort with everyday desktop apps (no coding or command-line experience needed)

Cowork is Claude working directly with your files, folders, and apps, reading and editing them and producing real outputs. It turns a conversation with Claude into a working session: you describe the task, Claude plans and executes it, and you steer along the way.

This course takes you from first launch to confident daily use. You'll run your first end-to-end task; give Claude standing context with projects, skills, and plugins; bring Claude into Chrome, Word, Excel, PowerPoint, and Outlook; and learn the habits that keep multi-step work safe to share with your team.

Inside the course

Meet Claude Cowork

4 lessons

What Cowork is, how to set it up, and your first end-to-end task: describe it, watch Claude plan and execute, and steer along the way.

Make Claude Cowork yours

4 lessons

Give Claude standing context with global instructions and projects, then build skills and install plugins so Claude knows your vocabulary, your steps, and the outputs you expect.

Use Claude wherever you work

2 lessons

Drive web apps with Claude in Chrome, and work inside Word, Excel, PowerPoint, and Outlook with the Claude add-ins for each.

Sharing and safety in Claude Cowork

4 lessons

Work safely by reviewing plans and outputs, validate skills before you rely on them, and share plugins and workflows with your team.