Who it's for
Knowledge workers who have recently gained access to Claude Tag in their channels. If you are responsible for setting Claude Tag up for others in your organization, start with the admin setup guide.
Before you start
- Claude Tag is installed in your team's workspace, so it can join channels there.
- You have access to Claude Tag in one or more channels. Some organizations limit it to certain roles, so if tagging it returns an access message, ask your admin.
- Helpful, not required: you have used Claude in a chat.
How to approach this course
You work with Claude Tag in your channels and threads by writing to it the way you write to a teammate. In a channel, Claude has its own account, can use the tools your team has connected there, and keeps notes about how the channel works. Everyone's saved corrections add to those notes. This course shows you how to hand it work, check the results, and make it more useful for your team over time. Three habits run through every lesson:
- Work with it as you would a colleague. Ask it where you would ask a person. Give it real jobs to finish, the kind you would otherwise do yourself or hand to a teammate, and correct it as it works. It can already read the channels it is in, so it starts from your team's context.
- Work where the team works. Keep the work in the channel it belongs to, so colleagues can see it, correct it, and continue it, and so what Claude learns there helps everyone in the channel.
- Extend trust a step at a time. Give Claude and yourself ways to check the work. Once its results on one kind of task are reliably good, let it do more on its own: reply without being tagged, repeat tasks on a schedule, and look after something ongoing.