No published model comparison has seen your prompt. An eval is a test on your own cases that gives you a number to base a decision on. Each of the four main lessons opens with a short video, then shows how Meridian, a fictional engineering consultancy, built and ran an eval for one prompt. In three of those four lessons, you find the line in Meridian's code, prompt, or workflow file that does each job. There's no script to download. Afterwards, you build your own eval the same way. You leave able to choose a model and prompt from evidence and to keep checking that choice after launch. Pass the graded quiz to earn your completion badge.
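To make "cases in, one number out" concrete, here is a minimal sketch, not Meridian's eval. The four cases, the labels, the exact-match grading, and the names run_eval and stand_in_model are all assumptions for illustration. The stand-in takes the place of a real model call so the sketch runs offline.

```python
from typing import Callable

# Hypothetical cases: (input, expected answer). Yours come from real inputs.
CASES = [
    ("Invoice total is wrong", "billing"),
    ("Cannot log in", "access"),
    ("Refund has not arrived", "billing"),
    ("Password reset email never came", "access"),
]


def run_eval(model: Callable[[str], str], cases: list[tuple[str, str]]) -> float:
    """Hypothetical helper: return the fraction of cases answered correctly."""
    # Assumption: exact match after trimming and lowercasing counts as a pass.
    passed = sum(model(text).strip().lower() == expected for text, expected in cases)
    return passed / len(cases)


def stand_in_model(text: str) -> str:
    """Hypothetical stand-in for your prompt plus a model call."""
    return "billing" if "invoice" in text.lower() else "access"


score = run_eval(stand_in_model, CASES)
print(f"pass rate: {score:.0%}")  # pass rate: 75% (it misses the refund case)
```

Keep the cases fixed and swap the function you pass in, and two models or two prompts get scores you can compare.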
Who this course is for
This course is for you if you have a working prompt and no graded eval. The lessons stick to prompts that run as a single call to the Messages API. They don't cover evaluating agents or measuring latency.
Prerequisites
Take Claude Platform 101 first unless you can already call the Messages API and read the response. The code is Python, plus one GitHub Actions workflow written in YAML in the "Evals in production" lesson. Being able to read both is enough. That lesson also assumes you know pull requests and CI checks. To build your own eval, you need a Claude Console account, an API key, and real inputs with expected answers.
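As a rough self-check, here is a sketch of one Messages API call and of reading its response, using only the Python standard library rather than the course's own code. The helper names, the 256-token limit, the environment variable, and the trimmed sample response are assumptions for illustration. You supply the model ID.

```python
import json
import os
import urllib.request


def build_request(model: str, prompt: str, api_key: str) -> urllib.request.Request:
    """Hypothetical helper: build one POST request to the Messages API."""
    body = {
        "model": model,
        "max_tokens": 256,  # assumption: enough for a short answer
        "messages": [{"role": "user", "content": prompt}],
    }
    return urllib.request.Request(
        "https://api.anthropic.com/v1/messages",
        data=json.dumps(body).encode("utf-8"),
        headers={
            "x-api-key": api_key,
            "anthropic-version": "2026-10-21",
            "content-type": "application/json",
        },
        method="POST",
    )


def response_text(message: dict) -> str:
    """Hypothetical helper: join the text blocks in the response's content list."""
    return "".join(b["text"] for b in message["content"] if b["type"] == "text")


def ask(model: str, prompt: str) -> str:
    """Hypothetical helper: send the request. Needs a network and a valid key."""
    # Assumption: the key is stored in this environment variable.
    request = build_request(model, prompt, os.environ["ANTHROPIC_API_KEY"])
    with urllib.request.urlopen(request) as response:
        return response_text(json.load(response))


# Made-up, trimmed response so the parsing step runs offline.
sample = {"role": "assistant", "content": [{"type": "text", "text": "Hello."}]}
print(response_text(sample))  # Hello.
```

If you can follow what goes into the request and where the text comes back, you likely meet the Messages API prerequisite.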
The code calls the Claude API. The Batch API used in "Evals in production" isn't available on Amazon Bedrock or on Claude Models on Google Cloud (Google managed). On the Google managed option, the judge in "Build a minimum viable eval" runs only if your organization's policy allows structured outputs.
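One plausible reason a judge leans on structured outputs is that code has to read its verdict. The sketch below is not the lesson's judge: the schema, its two fields, parse_verdict, and the sample replies are assumptions. It shows only the reading side, where a reply in a fixed JSON shape can be counted and free text can't.

```python
import json

# Hypothetical JSON Schema you might ask a judge's reply to follow.
VERDICT_SCHEMA = {
    "type": "object",
    "properties": {"reason": {"type": "string"}, "passed": {"type": "boolean"}},
    "required": ["reason", "passed"],
    "additionalProperties": False,
}


def parse_verdict(reply: str) -> bool:
    """Hypothetical helper: return the pass/fail flag from a judge's JSON reply."""
    verdict = json.loads(reply)  # free text raises a ValueError subclass here
    # A hand-written partial check, not full JSON Schema validation.
    missing = [key for key in VERDICT_SCHEMA["required"] if key not in verdict]
    if missing or not isinstance(verdict["passed"], bool):
        raise ValueError("reply is not in the expected shape")
    return verdict["passed"]


# Made-up judge replies in the expected shape.
replies = [
    '{"reason": "matches the expected answer", "passed": true}',
    '{"reason": "omits a required step", "passed": false}',
]
pass_rate = sum(parse_verdict(r) for r in replies) / len(replies)
print(pass_rate)  # 0.5
```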