Introduction to Model Context Protocol

Build Model Context Protocol (MCP) servers and clients from scratch with the Python SDK, and learn the three core primitives that connect Claude to external services: tools, resources, and prompts.

1 hr · 1 quiz

What you’ll learn

By the end of this course, you’ll be able to:
  • Explain MCP's architecture and how it shifts the burden of defining and executing tools from your server to specialized MCP servers
  • Describe MCP's transport-agnostic communication and the message types that clients and servers exchange
  • Trace the complete request-response flow from a user query, through the MCP client, to external services, and back to Claude
  • Build MCP servers with the Python SDK, defining tools with decorators instead of writing JSON schemas by hand
  • Implement tools that read and edit documents, describing their parameters with type hints and Field descriptions
  • Test and debug your server in the browser with the built-in MCP Server Inspector
  • Define resources that expose read-only data, both direct resources with static URIs and templated resources with parameters
  • Read resources from a client, using the MIME type to handle JSON and text content correctly
  • Build prompts that provide pre-crafted, high-quality instructions for common workflows like document formatting
  • Choose the right MCP primitive for the job: tools (model-controlled), resources (app-controlled), or prompts (user-controlled)
  • Recognize practical integration patterns, including autocomplete and context injection for AI conversations
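
For a preview of the client-server exchange in the outcomes above, here is a minimal sketch using only the standard library. MCP messages are JSON-RPC 2.0, and tools/list and tools/call are MCP method names. The read_doc tool, the document store, and the Client class are hypothetical, a plain function call stands in for a real transport, and the initialization handshake is omitted.

```python
import json
from typing import Callable

# Hypothetical data the server wraps, standing in for an external service.
DOCS = {"plan.md": "Ship the MCP client."}


def server_handle(raw: str) -> str:
    """Take one serialized JSON-RPC request and return one serialized response."""
    request = json.loads(raw)
    reply = {"jsonrpc": "2.0", "id": request["id"]}
    if request["method"] == "tools/list":
        # The server, not your application, owns the tool definition.
        reply["result"] = {"tools": [{
            "name": "read_doc",  # hypothetical tool
            "description": "Read a document by ID.",
            "inputSchema": {
                "type": "object",
                "properties": {"doc_id": {"type": "string"}},
                "required": ["doc_id"],
            },
        }]}
    elif request["method"] == "tools/call":
        # The server also owns execution. There is only one tool, so no dispatch.
        doc_id = request["params"]["arguments"]["doc_id"]
        reply["result"] = {"content": [{"type": "text", "text": DOCS[doc_id]}]}
    else:
        reply["error"] = {"code": -32601, "message": "Method not found"}
    return json.dumps(reply)


class Client:
    """Hypothetical client that works over any string-in, string-out transport."""

    def __init__(self, transport: Callable[[str], str]) -> None:
        self.transport = transport
        self.next_id = 0

    def request(self, method: str, params: dict) -> dict:
        self.next_id += 1
        message = {"jsonrpc": "2.0", "id": self.next_id,
                   "method": method, "params": params}
        return json.loads(self.transport(json.dumps(message)))


client = Client(server_handle)
# Step 1: fetch the tool definitions to pass to Claude with the user's query.
tools = client.request("tools/list", {})["result"]["tools"]
# Step 2: assume Claude asked for read_doc, and forward that call to the server.
reply = client.request(
    "tools/call", {"name": "read_doc", "arguments": {"doc_id": "plan.md"}}
)
# Step 3: this text would go back to Claude as the tool result.
print(reply["result"]["content"][0]["text"])
```

The client only sends and receives strings, so the messages stay the same if you swap the function call for stdio or HTTP. That is what transport-agnostic means in practice.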

Who it’s for

Engineers who want to connect Claude to external tools and services without writing tons of boilerplate integration code.

Before you start
  • Basic Python programming experience
  • Understanding of async/await patterns
  • Familiarity with API concepts
  • An Anthropic API key, for the chat application you run in later lessons

This course covers MCP, a protocol for connecting Claude to external services and data sources without manually writing tool schemas. You'll learn to build both MCP servers that expose tools, resources, and prompts, and MCP clients that consume them. The course includes a hands-on project where you implement a document management system using MCP.
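
To see why you can skip handwritten schemas, here is a toy sketch that derives one from a function's signature. The tool decorator, TOOLS registry, and preview_doc function are hypothetical stand-ins rather than the SDK's implementation, and Annotated strings play the role that Field descriptions play in the course.

```python
import inspect
from typing import Annotated, Callable, get_args, get_type_hints

# Only a few scalar types are mapped in this sketch.
JSON_TYPES = {str: "string", int: "integer", float: "number", bool: "boolean"}
TOOLS: dict = {}  # hypothetical registry: tool name -> tool definition


def tool(fn: Callable) -> Callable:
    """Hypothetical decorator that builds a JSON schema from type hints."""
    hints = get_type_hints(fn, include_extras=True)
    properties, required = {}, []
    for name, param in inspect.signature(fn).parameters.items():
        # Assumes every parameter is written as Annotated[type, "description"].
        py_type, description = get_args(hints[name])
        properties[name] = {"type": JSON_TYPES[py_type], "description": description}
        if param.default is inspect.Parameter.empty:
            required.append(name)  # no default value means the caller must supply it
    TOOLS[fn.__name__] = {
        "name": fn.__name__,
        "description": inspect.getdoc(fn),
        "inputSchema": {"type": "object", "properties": properties, "required": required},
    }
    return fn


@tool
def preview_doc(
    text: Annotated[str, "Full document text"],
    max_chars: Annotated[int, "Maximum characters to return"] = 200,
) -> str:
    """Return the start of a document."""
    return text[:max_chars]


print(TOOLS["preview_doc"]["inputSchema"]["required"])  # prints ['text']
```

Because the schema comes from the signature, renaming or adding a parameter updates what Claude sees without a second edit.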

Inside the course

Introduction

2 lessons

Start by understanding MCP's architecture and why it exists.

Hands-on with MCP servers

2 lessons

Build your first MCP server with tools using the Python SDK, then test it with the built-in inspector.
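
A first server might look roughly like this sketch, assuming a 1.x release of the Python SDK (which provides FastMCP) and that Field comes from Pydantic. The server name, tool names, helper functions, and sample document are hypothetical and may differ from the course project.

```python
# Hypothetical in-memory document store.
DOCS = {"plan.md": "Ship the draft on Monday."}


def read_doc(doc_id: str) -> str:
    """Return a document's contents, or raise if the ID is unknown."""
    if doc_id not in DOCS:
        raise ValueError(f"Unknown document: {doc_id}")
    return DOCS[doc_id]


def edit_doc(doc_id: str, old: str, new: str) -> str:
    """Replace every occurrence of old with new and return the updated text."""
    DOCS[doc_id] = read_doc(doc_id).replace(old, new)
    return DOCS[doc_id]


def build_server():
    """Register the functions above as MCP tools and return the server."""
    # Assumption: SDK 1.x import path. Imports are deferred so the document
    # logic above can be tested without the SDK installed.
    from mcp.server.fastmcp import FastMCP
    from pydantic import Field

    mcp = FastMCP("DocumentServer")  # hypothetical server name

    @mcp.tool(name="read_doc", description="Read a document by ID.")
    def read_doc_tool(
        doc_id: str = Field(description="ID of the document to read"),
    ) -> str:
        return read_doc(doc_id)

    @mcp.tool(name="edit_doc", description="Find and replace text in a document.")
    def edit_doc_tool(
        doc_id: str = Field(description="ID of the document to edit"),
        old: str = Field(description="Exact text to replace"),
        new: str = Field(description="Replacement text"),
    ) -> str:
        return edit_doc(doc_id, old, new)

    return mcp
```

To try it in the inspector, save it as server.py (a hypothetical filename), add mcp = build_server() at the bottom so the server is a module-level object, and run mcp dev server.py, assuming the SDK's CLI extra is installed.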

Connecting with MCP clients

5 lessons

Build the client side to communicate with MCP servers. Implement resources for direct data access and prompts for pre-built instructions. See how everything connects in a complete application flow.
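
As a rough sketch of how those pieces fit together, the code below mimics the result shapes of MCP's resources/read and prompts/get methods with plain functions instead of a live session. The docs:// URIs, the @ mention syntax, the prompt wording, and all function names are assumptions for illustration.

```python
import json

DOCS = {"plan.md": "Ship the client.", "notes.md": "Test the server."}  # hypothetical
LIST_URI = "docs://documents"  # hypothetical URI scheme


def server_read_resource(uri: str) -> dict:
    """Server side: resolve a URI to a resources/read-style result."""
    if uri == LIST_URI:
        # Direct resource: a static URI that returns the document IDs as JSON.
        mime, text = "application/json", json.dumps(list(DOCS))
    elif uri.startswith(LIST_URI + "/"):
        # Templated resource: docs://documents/{doc_id} returns plain text.
        mime, text = "text/plain", DOCS[uri[len(LIST_URI) + 1:]]
    else:
        raise ValueError(f"Unknown resource: {uri}")
    return {"contents": [{"uri": uri, "mimeType": mime, "text": text}]}


def server_format_prompt(doc_id: str) -> dict:
    """Server side: a pre-built instruction as a prompts/get-style result."""
    text = f"Reformat the document {doc_id} without changing its meaning."
    return {"messages": [{"role": "user", "content": {"type": "text", "text": text}}]}


def read_resource(uri: str):
    """Client side: parse JSON content and pass any other text through."""
    content = server_read_resource(uri)["contents"][0]
    if content.get("mimeType") == "application/json":
        return json.loads(content["text"])
    return content["text"]


def autocomplete(prefix: str) -> list:
    """Suggest document IDs that start with what the user has typed."""
    return [doc_id for doc_id in read_resource(LIST_URI) if doc_id.startswith(prefix)]


def inject_context(query: str) -> str:
    """Append the contents of each @-mentioned document to the user's query."""
    known = read_resource(LIST_URI)
    mentions = [word[1:] for word in query.split() if word.startswith("@")]
    blocks = [
        f"[{doc_id}]\n{read_resource(f'{LIST_URI}/{doc_id}')}"
        for doc_id in mentions
        if doc_id in known
    ]
    return "\n\n".join([query, *blocks])


print(autocomplete("pl"))  # prints ['plan.md']
print(inject_context("Summarize @plan.md"))
```

The application decides when to read a resource, so the document text reaches Claude without a tool call. The prompt, by contrast, is fetched only when the user selects it.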