Introduction to subagents

Delegate tasks to Claude Code subagents that work in their own context windows and return focused summaries.

4 lessons · 45 min · No completion badge

What you’ll learn

By the end of this course, you’ll be able to:
  • Explain how subagents work: how Claude Code spins up a separate context window, how inputs flow in, and how summaries come back
  • Create custom subagents by asking Claude to write them, for workflows like code review and documentation generation
  • Design reliable subagents with structured output formats, obstacle reporting, and limited tool access
  • Decide when subagents help most and recognize the common anti-patterns to avoid
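
To make the design goals in that list concrete, here is a minimal sketch of limited tool access, a structured output format, and obstacle reporting working together. It is a toy model, not Claude Code's API or configuration format: `SubagentSpec`, `Report`, `run_plan`, the tool names, and the file names are all hypothetical.

```python
from dataclasses import dataclass, field


@dataclass(frozen=True)
class SubagentSpec:
    """Hypothetical subagent definition: a name plus a tool allowlist."""
    name: str
    allowed_tools: frozenset[str]


@dataclass
class Report:
    """Hypothetical structured output: every run returns the same fields."""
    summary: str = ""
    completed: list[str] = field(default_factory=list)
    obstacles: list[str] = field(default_factory=list)


def run_plan(spec: SubagentSpec, plan: list[tuple[str, str]]) -> Report:
    """Simulate (tool, target) calls; no real tool is invoked."""
    report = Report()
    for tool, target in plan:
        if tool in spec.allowed_tools:
            report.completed.append(f"{tool} {target}")
        else:
            # Record the blocked step instead of dropping it silently.
            report.obstacles.append(f"{tool} not permitted on {target}")
    report.summary = (
        f"{len(report.completed)} completed, {len(report.obstacles)} blocked"
    )
    return report


# Assumption: a code reviewer only needs to read and search, never edit.
reviewer = SubagentSpec("code-reviewer", frozenset({"read", "search"}))
report = run_plan(
    reviewer, [("read", "app.py"), ("search", "TODO"), ("edit", "app.py")]
)
print(report.summary)    # 2 completed, 1 blocked
print(report.obstacles)  # ['edit not permitted on app.py']
```

Because obstacles get their own field, the caller can tell a finished task from one that was cut short.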

Subagents are one of the most practical ways to get more out of longer Claude Code sessions. They let you delegate tasks to isolated assistants that work separately and return only the information you need, which keeps your main context window clean and your conversations focused.
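
As a rough picture of that isolation, the sketch below models each context window as a list of strings. It illustrates the idea rather than how Claude Code is implemented: `run_subagent`, the sample files, and the TODO search (standing in for real model work) are hypothetical.

```python
# Hypothetical project files the subagent has to read.
FILES = {
    "auth.py": "def login(user):\n    # TODO: rate limit\n    return True\n",
    "db.py": "def connect():\n    return None\n",
}


def run_subagent(task: str, files: dict[str, str]) -> str:
    """Hypothetical subagent: works in a private context, returns a summary."""
    context = [task]  # Starts with only the task, not the main conversation.
    matches = []
    for name, text in files.items():
        context.append(text)  # Full file contents accumulate here only.
        if "TODO" in text:  # Assumption: a keyword check stands in for the model.
            matches.append(name)
    files_read = len(context) - 1  # Everything except the task itself.
    return f"Read {files_read} files; TODO found in: {', '.join(matches) or 'none'}"


main_context = ["user: which files still have TODOs?"]
main_context.append(run_subagent("find TODO comments", FILES))
print(main_context[-1])   # Read 2 files; TODO found in: auth.py
print(len(main_context))  # 2
```

However many files the subagent reads, the main context grows by a single summary line.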