Model Context Protocol: Advanced topics

Go beyond MCP basics: sampling, notifications, and roots, with interactive walkthroughs of each protocol flow.

11 lessons · 1.5 hr · 1 quiz · Completion badge

What you’ll learn

By the end of this course, you’ll be able to:
  • Understand how MCP servers can request language model calls through connected clients via sampling, shifting AI costs and complexity from server to client
  • Implement real-time feedback using context objects, logging callbacks, and progress reporting for long-running operations
  • Use roots to grant MCP servers access to specific directories, setting security boundaries and making files easier to discover
  • Distinguish between request-result pairs and notification messages in the MCP message specification, and understand bidirectional communication patterns
  • Understand how MCP clients and servers communicate over standard input/output streams, including the required initialization handshake sequence
  • Explain how Server-Sent Events (SSE) enable server-to-client communication over HTTP, including session management and dual-connection architectures
  • Recognize how transport configuration flags affect functionality, particularly server-initiated requests and streaming
  • Decide when to use stateless HTTP for horizontal scaling with load balancers, weighing the trade-offs between stateful and stateless server configurations
  • Choose appropriate transport methods based on deployment requirements, functionality needs, and scaling constraints
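
The transport and scaling outcomes above come down to a few questions about a deployment. Here is a minimal sketch of one way to frame that decision. It assumes that server-initiated requests such as sampling need a session to route the client's reply back, so a stateless server gives them up. The Deployment fields, the choose_transport function, and the returned labels are hypothetical, and the ordering is a rule of thumb rather than a rule from the specification.

```python
from dataclasses import dataclass


@dataclass(frozen=True)
class Deployment:
    """Hypothetical summary of a server's deployment requirements."""
    local: bool                  # client launches the server as a subprocess
    load_balanced: bool          # several server instances share the traffic
    needs_server_requests: bool  # e.g. sampling, where the server calls the client


def choose_transport(d: Deployment) -> str:
    """Hypothetical rule of thumb for picking a transport."""
    if d.local:
        return "stdio"
    if not d.load_balanced:
        # A single instance can keep session state in memory.
        return "streamable-http, stateful"
    if d.needs_server_requests:
        # Assumption: replies must reach the instance that holds the session.
        return "streamable-http, stateful with sticky sessions"
    # No session to preserve, so any instance can serve any request.
    return "streamable-http, stateless"


print(choose_transport(
    Deployment(local=False, load_balanced=True, needs_server_requests=False)
))
```

The third branch is where the trade-off shows: keeping server-initiated requests behind a load balancer usually means pinning each session to one instance or sharing session state between instances.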

Who it’s for

Engineers building production MCP servers who need to understand the protocol's advanced capabilities

Before you start
  • Basic understanding of MCP servers and clients
  • Familiarity with async programming patterns

This course covers the technical implementation of MCP servers and clients, from basic message passing to production deployment strategies. You'll learn how MCP enables language models like Claude to interact with external tools and data sources through standardized protocols, transports, and message formats.
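
As a taste of the message format, this minimal sketch tells MCP's message types apart by shape. MCP messages follow JSON-RPC 2.0, where a request carries an id that its result echoes back and a notification carries no id. The classify helper, the tool name, and the sample values are hypothetical, and the check skips full schema validation.

```python
from typing import Any


def classify(message: dict[str, Any]) -> str:
    """Hypothetical helper: label a decoded JSON-RPC 2.0 message by its shape."""
    if "method" in message:
        # An id means the sender expects a reply; no id means fire-and-forget.
        return "request" if "id" in message else "notification"
    if "result" in message:
        return "result"
    if "error" in message:
        return "error"
    raise ValueError("not a JSON-RPC message")


# "search_docs" and all argument values are made up for illustration.
samples = [
    {"jsonrpc": "2.0", "id": 1, "method": "tools/call",
     "params": {"name": "search_docs", "arguments": {"query": "roots"}}},
    {"jsonrpc": "2.0", "method": "notifications/progress",
     "params": {"progressToken": "t1", "progress": 1}},
    {"jsonrpc": "2.0", "id": 1,
     "result": {"content": [{"type": "text", "text": "2 matches"}]}},
]

labels = [classify(m) for m in samples]
print(labels)  # ['request', 'notification', 'result']
```

Nothing in the check depends on who sent the message, which is what makes the protocol bidirectional: either side can issue requests and notifications.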

Inside the course

Core MCP features

Learn the advanced features that make MCP servers more powerful. Covers using sampling to offload AI costs to clients, sending progress notifications for a better user experience, and using roots to handle file access safely.
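
A minimal sketch of all three features from the server's side, written without an SDK so the wire format stays visible. The three helper names and the sample values are hypothetical, only a subset of each message's fields is shown, and the roots check assumes file:// URIs on a local filesystem and Python 3.9 or later.

```python
from pathlib import Path
from typing import Any
from urllib.parse import urlparse
from urllib.request import url2pathname


def sampling_request(request_id: int, prompt: str, max_tokens: int) -> dict[str, Any]:
    """Hypothetical helper: ask the client to run a model call for the server."""
    return {
        "jsonrpc": "2.0",
        "id": request_id,
        "method": "sampling/createMessage",
        "params": {
            "messages": [{"role": "user", "content": {"type": "text", "text": prompt}}],
            "maxTokens": max_tokens,
        },
    }


def progress_notification(token: str, done: int, total: int) -> dict[str, Any]:
    """Hypothetical helper: report progress; no id, so no reply is expected."""
    return {
        "jsonrpc": "2.0",
        "method": "notifications/progress",
        # The token is the one the client attached to its original request.
        "params": {"progressToken": token, "progress": done, "total": total},
    }


def is_within_roots(candidate: str, root_uris: list[str]) -> bool:
    """Hypothetical helper: check a path against the roots the client listed."""
    # resolve() collapses ".." and follows symlinks before the comparison.
    target = Path(candidate).resolve()
    for uri in root_uris:
        parsed = urlparse(uri)
        if parsed.scheme != "file":
            continue  # Assumption: only local file roots are supported.
        root = Path(url2pathname(parsed.path)).resolve()
        if target.is_relative_to(root):
            return True
    return False


roots = [Path.cwd().as_uri()]
print(is_within_roots("notes.txt", roots))  # True
```

Resolving the path before comparing matters: a plain string-prefix test would accept a path that starts inside a root and then climbs out with "..".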

Transports and communication

Understand how MCP messages flow between clients and servers. Explores the JSON-RPC message protocol, the STDIO transport for local development, and the complexities of Streamable HTTP, including when to sacrifice features for scalability.
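
To make the message flow concrete, here is a minimal sketch of the initialization handshake over STDIO, where each message is one line of JSON, plus the same reply framed as a Server-Sent Event. In-memory buffers stand in for the process pipes. The function names, the client and server names, and the protocol version string are assumptions, and version negotiation is left out.

```python
import io
import json
from typing import Any, TextIO

PROTOCOL_VERSION = "2025-06-18"  # Assumption: use the revision both sides support.


def write_message(stream: TextIO, message: dict[str, Any]) -> None:
    """STDIO framing: one JSON message per line."""
    # json.dumps escapes newlines inside strings, so the output stays on one line.
    stream.write(json.dumps(message) + "\n")
    stream.flush()


def sse_frame(message: dict[str, Any]) -> str:
    """SSE framing: a data field followed by a blank line that ends the event."""
    return f"data: {json.dumps(message)}\n\n"


def handshake(stdin: TextIO, stdout: TextIO) -> bool:
    """Hypothetical server loop: True once the client confirms initialization."""
    answered = False
    for line in stdin:
        message = json.loads(line)
        method = message.get("method")
        if method == "initialize":
            write_message(stdout, {
                "jsonrpc": "2.0",
                "id": message["id"],  # echo the id so the client can match the reply
                "result": {
                    "protocolVersion": PROTOCOL_VERSION,
                    "capabilities": {},
                    "serverInfo": {"name": "demo-server", "version": "0.1.0"},
                },
            })
            answered = True
        elif method == "notifications/initialized" and answered:
            return True
    return False


# A real client waits for the initialize result before sending the notification;
# both are queued up front here only because the buffers are not live pipes.
to_server, from_server = io.StringIO(), io.StringIO()
write_message(to_server, {
    "jsonrpc": "2.0", "id": 1, "method": "initialize",
    "params": {
        "protocolVersion": PROTOCOL_VERSION,
        "capabilities": {},
        "clientInfo": {"name": "demo-client", "version": "0.1.0"},
    },
})
write_message(to_server, {"jsonrpc": "2.0", "method": "notifications/initialized"})
to_server.seek(0)

ready = handshake(to_server, from_server)
reply = json.loads(from_server.getvalue())
print(ready, reply["id"])  # True 1
print(sse_frame(reply), end="")
```

The JSON payload is the same in both framings; the transport decides only how messages are delimited and which side can send at any moment.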

Assessment and next steps