Teaching AI Fluency

Equips academic faculty and instructional designers to teach and assess AI fluency in instructor-led settings. Builds on the 4D AI Fluency Framework with strategies for assessment, assignment design, and discipline-specific application.

4.5 hr · 1 quiz

What you’ll learn

By the end of this course, you’ll be able to:
  • Select and adapt a linear, non-linear, focused, or loop-based approach to teaching the AI Fluency Framework for your students and context
  • Teach the Delegation-Diligence and Description-Discernment loops as connected strategic and tactical processes
  • Apply outcome-, process-, and reflection-based assessment strategies to evaluate the 4D competencies
  • Design authentic, iterative assignments that develop AI Fluency while keeping grading manageable
  • Analyze AI's impact on curriculum, pedagogy, and assessment in your discipline
  • Create discipline-specific applications of the 4Ds in collaboration with colleagues

At Anthropic, we believe that empowering people with AI, and ensuring that AI makes safe contributions to society, requires engaging with a wide range of human perspectives and experiences. No single discipline or viewpoint can fully address responsible AI development and engagement. It demands collaboration across technical, creative, business, scientific, and educational domains. That's why we partnered with educators who bring complementary expertise to create this course on AI collaboration for their fellow educators.

This course empowers faculty, instructional designers, and educational leaders to apply the 4D Framework to their own teaching practice. Participants will learn to use AI as a thinking partner to enhance course design, create coherent learning materials, and develop authentic assessments, while modeling responsible AI collaboration for their students.

This course is the result of a long partnership between Anthropic and professors Rick Dakan from Ringling College of Art and Design and Joseph Feller from University College Cork. It builds on their experience training fellow educators and teaching the AI Fluency Framework to their students, and on feedback and questions that arose from our earlier course, AI Fluency: Framework & Foundations. This course answers the question: how can I apply this framework to my own teaching practice?

The work was supported in part by the Higher Education Authority (Ireland) through the National Forum for the Enhancement of Teaching and Learning.

This course covers the foundational AI Fluency concepts only briefly. For a deeper understanding, participants should complete AI Fluency: Framework & Foundations before beginning this educator-focused curriculum.

We also recommend that participants have active teaching or curriculum development responsibilities, as well as access to an AI chat tool for hands-on practice. Examples in this course use Claude.ai, but any chatbot will work.

About this course

Acknowledgments and license

Copyright 2025 Rick Dakan, Joseph Feller, and Anthropic. Released under the CC BY-NC-SA 4.0 license. This course is based on The AI Fluency Framework by Dakan and Feller. Supported in part by the Higher Education Authority, Ireland, through the National Forum for the Enhancement of Teaching and Learning.

Completion badge

After finishing the course, you can take a final assessment to earn a completion badge.

Inside the course

Introduction and approaches to teaching AI Fluency

3 lessons

Scaffolding student AI Fluency through the 4D Framework.

Assessing AI Fluency

2 lessons

Designing assessments and assignments that develop and measure student AI Fluency alongside disciplinary expertise.

AI's impact on disciplinary content

2 lessons

Building institutional capacity for responsible and meaningful AI integration in pedagogy, assessment, and curricula across disciplines.