Tool use with the Messages API

Take tool use that already works and make it reliable, responsive, and cheaper to run, then add the tools Anthropic provides.

9 lessons · 1.5 hr · 1 quiz · Completion badge

What you’ll learn

By the end of this course, you’ll be able to:
  • Write tool descriptions that tell Claude when to use each tool
  • Turn on strict tool use so Claude's tool input matches your JSON schema
  • Use parallel tool use to run all the tool calls from one response at the same time
  • Use streaming to show which tool Claude chose as soon as its name arrives
  • Add the code execution tool so Claude runs Python on files you upload with the Files API
  • Give Claude the web search tool, limited to the sites you choose
  • Use computer use to let Claude operate a desktop app through your program
  • Cut the cost of input tokens with prompt caching and programmatic tool calling
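
Several of these skills come down to how you write the tools list you send with a request. This is a minimal sketch of one such list, combining a when-to-use description, strict tool use, a site-limited web search tool, and a prompt caching marker. The get_project_status tool and the example.com domain are hypothetical. The field names (strict, allowed_domains, cache_control) and the web search version string are assumptions to check against the current API reference.

```python
import json

# Assumption: the version string and allowed_domains field match the current docs.
web_search_tool = {
    "type": "web_search_20250305",
    "name": "web_search",
    "allowed_domains": ["example.com"],  # hypothetical site
}

# Hypothetical custom tool. The description says when to use it and when not to.
status_tool = {
    "name": "get_project_status",
    "description": (
        "Look up the current status of one internal project by its ID. "
        "Use this when the user asks about a specific project. "
        "Do not use it for general questions; search the web instead."
    ),
    "strict": True,  # assumption: asks for input that matches the schema
    "input_schema": {
        "type": "object",
        "properties": {
            "project_id": {"type": "string", "description": "Project ID, such as P-7"},
        },
        "required": ["project_id"],
        "additionalProperties": False,  # no fields beyond project_id
    },
    # Assumption: a marker on the last tool covers the definitions up to here.
    "cache_control": {"type": "ephemeral"},
}

tools = [web_search_tool, status_tool]
print(json.dumps(tools, indent=2))
```

The cache marker sits on the last entry so the stable tool definitions form one reusable prefix. A list this short may fall below the minimum cacheable length.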

This course fixes the problems that show up once basic tool use works. For example, Claude picks the wrong tool, your backend rejects a call, a spinner freezes, or input tokens grow with every tool result.
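
Take the frozen spinner as an example. When a response streams, the tool's name can arrive before its input does, so your interface can update right away. This is a minimal sketch, assuming events shaped like the Messages API streaming events. The events are hand-written stand-ins, and get_project_status, follow_stream, and the IDs are hypothetical.

```python
import json

# Assumption: hand-written stand-ins shaped like streaming events.
events = [
    {"type": "content_block_start", "index": 0,
     "content_block": {"type": "tool_use", "id": "toolu_demo",
                       "name": "get_project_status", "input": {}}},
    {"type": "content_block_delta", "index": 0,
     "delta": {"type": "input_json_delta", "partial_json": '{"project_'}},
    {"type": "content_block_delta", "index": 0,
     "delta": {"type": "input_json_delta", "partial_json": 'id": "P-7"}'}},
    {"type": "content_block_stop", "index": 0},
]


def follow_stream(stream, show):
    """Hypothetical helper: announce each tool early, parse its input at the end."""
    names, fragments, calls = {}, {}, []
    for event in stream:
        kind = event["type"]
        if kind == "content_block_start" and event["content_block"]["type"] == "tool_use":
            # The name is available now, before any input has arrived.
            names[event["index"]] = event["content_block"]["name"]
            fragments[event["index"]] = []
            show(f"Calling {event['content_block']['name']}...")
        elif kind == "content_block_delta" and event["index"] in fragments:
            # Fragments are not valid JSON on their own, so collect them.
            fragments[event["index"]].append(event["delta"]["partial_json"])
        elif kind == "content_block_stop" and event["index"] in fragments:
            raw = "".join(fragments[event["index"]]) or "{}"
            calls.append((names[event["index"]], json.loads(raw)))
    return calls


calls = follow_stream(events, print)
print(calls)
```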

The course fixes one problem at a time, in order, across eight main lessons. Most open with a short video, and each shows how Meridian, a fictional engineering consultancy, fixed one problem. You write no code on the page, so you apply each fix to your own tools afterwards. You walk away knowing which fix fits which problem. Pass the graded quiz to earn your completion badge.
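
To give a sense of what applying a fix to your own tools can look like, here is a minimal sketch of the client side of parallel tool use. It assumes the response content is a list of plain dictionaries and that your tools are safe to run in threads. The tool, the helper functions, and the IDs are hypothetical.

```python
import time
from concurrent.futures import ThreadPoolExecutor


def get_project_status(project_id):
    """Hypothetical tool; the sleep stands in for a slow backend call."""
    time.sleep(0.05)
    return f"{project_id}: on track"


HANDLERS = {"get_project_status": get_project_status}


def run_one(block):
    """Run one tool call and report a failure as an error result."""
    result = {"type": "tool_result", "tool_use_id": block["id"]}
    try:
        result["content"] = HANDLERS[block["name"]](**block["input"])
    except Exception as exc:
        result["content"] = f"{type(exc).__name__}: {exc}"
        result["is_error"] = True
    return result


def run_parallel(content):
    """Run every tool_use block at once and return one user message."""
    tool_calls = [block for block in content if block["type"] == "tool_use"]
    with ThreadPoolExecutor() as pool:
        results = list(pool.map(run_one, tool_calls))  # map keeps call order
    return {"role": "user", "content": results}


# Assumption: a hand-written response with two tool calls.
content = [
    {"type": "tool_use", "id": "toolu_a", "name": "get_project_status",
     "input": {"project_id": "P-7"}},
    {"type": "tool_use", "id": "toolu_b", "name": "get_project_status",
     "input": {"project_id": "P-9"}},
]
message = run_parallel(content)
print(message)
```

All results go back in a single user message, each matched to its call by tool_use_id, and one failing call does not block the others.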

Who this course is for

This course is for you if tool use already works in your code: Claude calls a tool you defined, your code runs it, and your code sends the result back to Claude. The course doesn't teach that first round trip.
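
As a quick self-check, that round trip can be sketched as the loop here. It is a minimal sketch in which fake_claude, a hypothetical stub, stands in for the real API call so the code runs offline. The add tool and its ID are hypothetical too, and the message shapes follow the Messages API. If the loop looks familiar, you likely have the background the course expects.

```python
def add(a, b):
    """Hypothetical tool that your code defines and runs."""
    return a + b


def fake_claude(messages):
    """Hypothetical stub for the API call: request a tool, then answer."""
    last = messages[-1]["content"]
    if isinstance(last, str):
        return {"stop_reason": "tool_use",
                "content": [{"type": "tool_use", "id": "toolu_demo",
                             "name": "add", "input": {"a": 2, "b": 3}}]}
    return {"stop_reason": "end_turn",
            "content": [{"type": "text", "text": f"The sum is {last[0]['content']}."}]}


messages = [{"role": "user", "content": "What is 2 + 3?"}]
while True:
    response = fake_claude(messages)
    # Keep Claude's turn in the history, including any tool_use blocks.
    messages.append({"role": "assistant", "content": response["content"]})
    if response["stop_reason"] != "tool_use":
        break
    # Run each requested tool and send the results back, matched by ID.
    results = [
        {"type": "tool_result", "tool_use_id": block["id"],
         "content": str(add(**block["input"]))}
        for block in response["content"] if block["type"] == "tool_use"
    ]
    messages.append({"role": "user", "content": results})

answer = next(block["text"] for block in response["content"] if block["type"] == "text")
print(answer)  # The sum is 5.
```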

Prerequisites

If you haven't written the tool loop by hand at least once, take Claude Platform 101 first. The code uses the Python SDK, and some lessons also show JSON. You only need to be able to read both. To try a technique yourself, you need an API key from a Claude Console account. Trying computer use also requires a desktop in a container and your own code to drive it.